# Architecture overview
Source: https://modelcontextprotocol.io/docs/2026-07-28/learn/architecture

This overview of the Model Context Protocol (MCP) discusses its [scope](#scope) and [core concepts](#concepts-of-mcp), and provides an [example](#example) demonstrating each core concept.

Because MCP SDKs abstract away many concerns, most developers will likely find the [data layer protocol](#data-layer-protocol) section to be the most useful. It discusses how MCP servers can provide context to an AI application.

For specific implementation details, please refer to the documentation for your [language-specific SDK](/docs/2026-07-28/sdk).

## Scope

The Model Context Protocol includes the following projects:

* [MCP Specification](https://modelcontextprotocol.io/specification/latest): A specification of MCP that outlines the implementation requirements for clients and servers.
* [MCP SDKs](/docs/2026-07-28/sdk): SDKs for different programming languages that implement MCP.
* **MCP Development Tools**: Tools for developing MCP servers and clients, including the [MCP Inspector](https://github.com/modelcontextprotocol/inspector).
* [MCP Reference Server Implementations](https://github.com/modelcontextprotocol/servers): Reference implementations of MCP servers.

> [!NOTE]
>
> MCP focuses solely on the protocol for context exchange. It does not dictate
> how AI applications use LLMs or manage the provided context.

## Concepts of MCP

### Participants

MCP follows a client-server architecture in which an MCP host (an AI application like [Claude Code](https://www.anthropic.com/claude-code) or [Claude Desktop](https://www.claude.ai/download)) establishes connections to one or more MCP servers. The host does this by creating one MCP client for each MCP server. Each MCP client maintains a dedicated connection with its corresponding MCP server.

Local MCP servers that use the STDIO transport typically serve a single MCP client, whereas remote MCP servers that use the Streamable HTTP transport typically serve many MCP clients.

The key participants in the MCP architecture are:

* **MCP Host**: The AI application that coordinates and manages one or more MCP clients
* **MCP Client**: A component that maintains a connection to an MCP server and obtains context from it for the MCP host to use
* **MCP Server**: A program that provides context to MCP clients

**For example**: Visual Studio Code acts as an MCP host. When Visual Studio Code establishes a connection to an MCP server, such as the [Sentry MCP server](https://docs.sentry.io/product/sentry-mcp/), the Visual Studio Code runtime instantiates an MCP client object that maintains the connection to the Sentry MCP server.
When Visual Studio Code subsequently connects to another MCP server, such as the [local filesystem server](https://github.com/modelcontextprotocol/servers/tree/main/src/filesystem), the Visual Studio Code runtime instantiates an additional MCP client object to maintain this connection.

```mermaid theme={null}
graph TB
    subgraph "MCP Host (AI Application)"
        Client1["MCP Client 1"]
        Client2["MCP Client 2"]
        Client3["MCP Client 3"]
        Client4["MCP Client 4"]
    end

    ServerA["MCP Server A - Local<br/>(e.g. Filesystem)"]
    ServerB["MCP Server B - Local<br/>(e.g. Database)"]
    ServerC["MCP Server C - Remote<br/>(e.g. Sentry)"]

    Client1 ---|"Dedicated<br/>connection"| ServerA
    Client2 ---|"Dedicated<br/>connection"| ServerB
    Client3 ---|"Dedicated<br/>connection"| ServerC
    Client4 ---|"Dedicated<br/>connection"| ServerC
```

Note that **MCP server** refers to the program that serves context data, regardless of
where it runs. MCP servers can execute locally or remotely. For example, when
Claude Desktop launches the [filesystem
server](https://github.com/modelcontextprotocol/servers/tree/main/src/filesystem),
the server runs locally on the same machine because it uses the STDIO
transport. This is commonly referred to as a "local" MCP server. The official
[Sentry MCP server](https://docs.sentry.io/product/sentry-mcp/) runs on the
Sentry platform and uses the Streamable HTTP transport. This is commonly
referred to as a "remote" MCP server.
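The relationship between the host, its clients, and their servers can be modeled in a few lines. This is a minimal sketch rather than SDK code: the `ServerConfig`, `McpClient`, and `McpHost` classes and the transport labels are hypothetical, and no real connection is opened.

```python
from dataclasses import dataclass, field


@dataclass(frozen=True)
class ServerConfig:
    """Hypothetical description of a server the host connects to."""

    name: str
    transport: str  # Assumed labels: "stdio" (local) or "streamable-http" (remote)


@dataclass
class McpClient:
    """Hypothetical client bound to exactly one server."""

    server: ServerConfig


@dataclass
class McpHost:
    """Hypothetical host that owns and coordinates all clients."""

    clients: list[McpClient] = field(default_factory=list)

    def connect(self, server: ServerConfig) -> McpClient:
        # Each connection gets its own client, even when the server is shared.
        client = McpClient(server)
        self.clients.append(client)
        return client


host = McpHost()
host.connect(ServerConfig("filesystem", "stdio"))
host.connect(ServerConfig("database", "stdio"))
sentry = ServerConfig("sentry", "streamable-http")
host.connect(sentry)
host.connect(sentry)
print(len(host.clients))  # 4
```

As in the diagram, four clients talk to three servers: a client never spans two servers, but a remote server can serve several clients.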

### Layers

MCP consists of two layers:

* **Data layer**: Defines the JSON-RPC-based protocol for client-server communication, including capability and version discovery and core primitives such as tools, resources, prompts, and notifications.
* **Transport layer**: Defines the communication mechanisms and channels that enable data exchange between clients and servers, including transport-specific connection establishment, message framing, and authorization.

Conceptually, the data layer is the inner layer, while the transport layer is the outer layer.

#### Data layer

The data layer implements an exchange protocol, based on [JSON-RPC 2.0](https://www.jsonrpc.org/), that defines the message structure and semantics.
This layer includes:

* **Discovery**: Lets clients query a server's supported protocol versions, capabilities, and identity through the `server/discover` request
* **Server features**: Enable servers to provide core functionality to the client, including tools for AI actions, resources for context data, and prompts for interaction templates
* **Client features**: Enable servers to elicit input from the user
* **Utility features**: Support additional capabilities like notifications for real-time updates and progress tracking for long-running operations

#### Transport layer

The transport layer manages communication channels and authentication between clients and servers. It handles connection establishment, message framing, and secure communication between MCP participants.

MCP supports two transport mechanisms:

* **Stdio transport**: Uses standard input/output streams for direct communication between processes on the same machine, with no network overhead.
* **Streamable HTTP transport**: Uses HTTP POST for client-to-server messages with optional Server-Sent Events for streaming capabilities. This transport enables remote server communication and supports standard HTTP authentication methods including bearer tokens, API keys, and custom headers. MCP recommends using OAuth to obtain authentication tokens.

The transport layer hides communication details from the data layer, so the same JSON-RPC 2.0 message format works across all transport mechanisms.
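To make that separation concrete, the sketch below frames one message for each transport. It assumes newline-delimited framing for stdio, and the helper names, URL, and token are hypothetical. The HTTP headers shown are a simplified subset, so consult the transport specification for the full set.

```python
import json
import urllib.request

# The per-request `_meta` field is omitted here for brevity.
message = {"jsonrpc": "2.0", "id": 1, "method": "tools/list"}


def frame_for_stdio(msg: dict) -> bytes:
    """Hypothetical helper. Assumes one JSON message per line."""
    # json.dumps escapes newlines inside strings, so the output is a single line.
    return json.dumps(msg).encode("utf-8") + b"\n"


def frame_for_http(msg: dict, url: str, token: str) -> urllib.request.Request:
    """Hypothetical helper. Builds the POST request without sending it."""
    return urllib.request.Request(
        url,
        data=json.dumps(msg).encode("utf-8"),
        headers={  # Assumed, simplified header set
            "Content-Type": "application/json",
            "Accept": "application/json, text/event-stream",
            "Authorization": f"Bearer {token}",
        },
        method="POST",
    )


line = frame_for_stdio(message)
request = frame_for_http(message, "https://mcp.example.com/mcp", "example-token")
print(json.loads(line) == json.loads(request.data))  # True
```

Only the envelope differs: framing and authentication belong to the transport, while the JSON-RPC payload is identical.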

### Data Layer Protocol

A core part of MCP is defining the schema and semantics of the messages exchanged between MCP clients and MCP servers. Developers will likely find the data layer, in particular the set of [primitives](#primitives), the most interesting part of MCP, because it defines how MCP servers share context with MCP clients.

MCP uses [JSON-RPC 2.0](https://www.jsonrpc.org/) as its underlying RPC protocol. Clients send requests and servers respond to them. Servers can request input from the client through the [Multi Round-Trip Requests](/specification/2026-07-28/basic/patterns/mrtr) pattern. Notifications can be used when no response is required.
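The three JSON-RPC message kinds can be told apart by which fields are present. A minimal sketch follows, in which `classify` is a hypothetical helper and the sample messages are trimmed (no `_meta`).

```python
def classify(message: dict) -> str:
    """Hypothetical helper: name the kind of a JSON-RPC 2.0 message."""
    if message.get("jsonrpc") != "2.0":
        raise ValueError("not a JSON-RPC 2.0 message")
    if "method" in message:
        # A request has an id to correlate its response; a notification has none.
        return "request" if "id" in message else "notification"
    if "result" in message or "error" in message:
        return "response"
    raise ValueError("unrecognized message shape")


print(classify({"jsonrpc": "2.0", "id": 1, "method": "tools/list"}))  # request
print(classify({"jsonrpc": "2.0", "id": 1, "result": {}}))  # response
print(classify({"jsonrpc": "2.0", "method": "notifications/tools/list_changed"}))  # notification
```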

#### Statelessness and discovery

MCP is a stateless protocol: every request contains all the information needed to process it, so servers infer nothing from previous requests. Each request carries, in its `_meta` field, the protocol version and the capabilities relevant to that request (capabilities are the features and operations that a client or server supports, such as tools, resources, or prompts). Clients should also identify themselves in the same field unless configured not to. Servers advertise their supported versions and capabilities in response to the [`server/discover`](/specification/2026-07-28/server/discover) request, which every server must implement and which clients may send before any other request. See the [specification](/specification/2026-07-28/basic/index#statelessness) for details; the [example](#example) shows the per-request metadata and the discovery sequence.
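One way to keep every request self-contained is to attach `_meta` in a single place. In this minimal sketch, the `_meta` keys and values match the [example](#example) section, while `build_request` and its `identify` flag are hypothetical. SDKs typically handle this step for you.

```python
import itertools
from typing import Optional

_request_ids = itertools.count(1)


def build_request(method: str, params: Optional[dict] = None, *, identify: bool = True) -> dict:
    """Hypothetical helper: build a request that needs no prior session state."""
    meta = {
        # Version and capabilities accompany every request.
        "io.modelcontextprotocol/protocolVersion": "2026-07-28",
        "io.modelcontextprotocol/clientCapabilities": {"elicitation": {}},
    }
    if identify:
        # Identity is included unless the client is configured otherwise.
        meta["io.modelcontextprotocol/clientInfo"] = {
            "name": "example-client",
            "version": "1.0.0",
        }
    return {
        "jsonrpc": "2.0",
        "id": next(_request_ids),
        "method": method,
        "params": {**(params or {}), "_meta": meta},
    }


discover = build_request("server/discover")
anonymous = build_request("tools/list", identify=False)
```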

#### Primitives

MCP primitives are the most important concept within MCP. They define what clients and servers can offer each other. These primitives specify the types of contextual information that can be shared with AI applications and the range of actions that can be performed.

MCP defines three core primitives that *servers* can expose:

* **Tools**: Executable functions that AI applications can invoke to perform actions (e.g., file operations, API calls, database queries)
* **Resources**: Data sources that provide contextual information to AI applications (e.g., file contents, database records, API responses)
* **Prompts**: Reusable templates that help structure interactions with language models (e.g., system prompts, few-shot examples)

Each primitive type has associated methods for discovery (`*/list`), and for either retrieval (`resources/read`, `prompts/get`) or execution (`tools/call`).
MCP clients use the `*/list` methods to discover available primitives. For example, a client can list the available tools (`tools/list`), provide them to a model, and execute the ones that the model calls (`tools/call`). Because clients fetch listings at runtime, the set of available primitives can change over time.

As a concrete example, consider an MCP server that provides context about a database. It can expose tools for querying the database, a resource that contains the schema of the database, and a prompt that includes few-shot examples for interacting with the tools.
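A minimal sketch of such a database server is shown below, using a plain dispatch table instead of an SDK. The table, the `find_user` tool, the `db://schema` URI, and the `query_examples` prompt are hypothetical, and the result shapes are simplified (no `resultType`, `_meta`, or error handling).

```python
import sqlite3

# Hypothetical in-memory database.
SCHEMA = "CREATE TABLE users (id INTEGER PRIMARY KEY, name TEXT)"
db = sqlite3.connect(":memory:")
db.execute(SCHEMA)
db.executemany("INSERT INTO users (name) VALUES (?)", [("Ada",), ("Grace",)])


def call_tool(params: dict) -> dict:
    """Tool: performs an action. Assumes find_user is the only tool."""
    row = db.execute(
        "SELECT id FROM users WHERE name = ?", (params["arguments"]["name"],)
    ).fetchone()
    text = f"id={row[0]}" if row else "not found"
    return {"content": [{"type": "text", "text": text}]}


def read_resource(params: dict) -> dict:
    """Resource: provides data. Assumes the schema is the only resource."""
    return {"contents": [{"uri": params["uri"], "text": SCHEMA}]}


def get_prompt(params: dict) -> dict:
    """Prompt: returns a reusable few-shot template."""
    example = 'To look up Ada, call find_user with {"name": "Ada"}.'
    return {"messages": [{"role": "user", "content": {"type": "text", "text": example}}]}


HANDLERS = {
    "tools/call": call_tool,
    "resources/read": read_resource,
    "prompts/get": get_prompt,
}

found = HANDLERS["tools/call"]({"name": "find_user", "arguments": {"name": "Grace"}})
schema = HANDLERS["resources/read"]({"uri": "db://schema"})
prompt = HANDLERS["prompts/get"]({"name": "query_examples"})
print(found["content"][0]["text"])  # id=2
```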

For more details about server primitives, see [server concepts](./server-concepts).

MCP also defines primitives that *clients* can expose. These primitives allow MCP server authors to build richer interactions.

* **Elicitation**: Allows servers to request additional information from users, for example to fill in a missing input or to confirm an action. Servers request user input with the `elicitation/create` method.

Elicitation requests are delivered through the [Multi Round-Trip Requests](/specification/2026-07-28/basic/patterns/mrtr) pattern, explained in the [elicitation overview](/docs/2026-07-28/learn/client-concepts#elicitation).

For more details about client primitives, see [client concepts](./client-concepts).

Roots and sampling, which are client features, and protocol logging, which is a server feature, are [deprecated](/specification/2026-07-28/deprecated) as of protocol version `2026-07-28`. New implementations should use the following alternatives:

* **Roots**: Pass directories or files through tool parameters, resource URIs, or server configuration.
* **Sampling**: Integrate directly with LLM provider APIs. The protocol does not define a replacement for requesting completions through the client.
* **Logging**: [Log to `stderr`](/docs/2026-07-28/tools/debugging#implementing-logging) for stdio servers, or use [OpenTelemetry](https://opentelemetry.io/).
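For stdio servers, `stdout` carries protocol messages, so diagnostics belong on `stderr`. A minimal sketch using the standard `logging` module follows. The logger name and `send` helper are hypothetical, newline-delimited framing is assumed, and an in-memory buffer stands in for `stdout`.

```python
import io
import json
import logging
import sys

logger = logging.getLogger("example-server")  # Hypothetical logger name
logger.addHandler(logging.StreamHandler(sys.stderr))
logger.setLevel(logging.INFO)


def send(message: dict, out=sys.stdout) -> None:
    """Hypothetical helper: log to stderr, write only protocol data to `out`."""
    logger.info("sending response id=%s", message.get("id"))
    out.write(json.dumps(message) + "\n")  # Assumes one message per line
    out.flush()


captured = io.StringIO()  # Stands in for stdout
send({"jsonrpc": "2.0", "id": 1, "result": {}}, out=captured)
```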

Besides server and client primitives, the protocol supports optional [extensions](/extensions/overview) that build on the core protocol. For example, the [Tasks extension](/extensions/tasks/overview) lets servers return a durable handle for long-running requests, so clients can poll for status and retrieve the result later.

#### Notifications

The protocol supports real-time notifications that enable dynamic updates between servers and clients. For example, when a server's available tools change (such as when new functionality becomes available or existing tools are modified), the server can notify subscribed clients of the change. Notifications are JSON-RPC 2.0 notification messages, which expect no response. Change notifications are opt-in: the client opens a long-lived [`subscriptions/listen`](/specification/2026-07-28/basic/patterns/subscriptions) stream naming the notification types it wants to receive, and the server delivers matching notifications on that stream.
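On the server side, opt-in delivery amounts to checking each subscription's filter before sending. In this minimal sketch, `SubscriptionHub` is hypothetical, a list stands in for each long-lived stream, and the acknowledgment step is omitted.

```python
# Maps a notification method to the filter key that enables it.
FILTER_FOR_METHOD = {"notifications/tools/list_changed": "toolsListChanged"}


class SubscriptionHub:
    """Hypothetical server-side registry of open subscriptions."""

    def __init__(self) -> None:
        self._subscriptions = []  # (listen request id, filter, stream) tuples

    def listen(self, request_id: int, notifications: dict) -> list:
        stream = []  # Assumption: a list stands in for the real stream
        self._subscriptions.append((request_id, notifications, stream))
        return stream

    def publish(self, method: str) -> None:
        key = FILTER_FOR_METHOD[method]
        for request_id, notifications, stream in self._subscriptions:
            if notifications.get(key):  # Skip streams that did not opt in
                stream.append({
                    "jsonrpc": "2.0",
                    "method": method,
                    "params": {
                        "_meta": {"io.modelcontextprotocol/subscriptionId": request_id}
                    },
                })


hub = SubscriptionHub()
opted_in = hub.listen(4, {"toolsListChanged": True})
opted_out = hub.listen(7, {})
hub.publish("notifications/tools/list_changed")
print(len(opted_in), len(opted_out))  # 1 0
```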

## Example

### Data Layer

This section provides a step-by-step walkthrough of an MCP client-server interaction, focusing on the data layer protocol. We'll demonstrate discovery, tool operations, and notifications using JSON-RPC 2.0 messages.

**1. Discovery**

As described in the [statelessness and discovery](#statelessness-and-discovery) section, every MCP request carries the protocol version and client capabilities in its `_meta` field, and clients should also include their identity there. A client that wants to learn what a server supports before issuing other requests sends a `server/discover` request, which every server must implement. The discovery response is typically cacheable, so the client can reuse it instead of repeating discovery before every request.

```json Discover Request theme={null}
{
  "jsonrpc": "2.0",
  "id": 1,
  "method": "server/discover",
  "params": {
    "_meta": {
      "io.modelcontextprotocol/protocolVersion": "2026-07-28",
      "io.modelcontextprotocol/clientInfo": {
        "name": "example-client",
        "version": "1.0.0"
      },
      "io.modelcontextprotocol/clientCapabilities": {
        "elicitation": {}
      }
    }
  }
}
```

```json Discover Response theme={null}
{
  "jsonrpc": "2.0",
  "id": 1,
  "result": {
    "resultType": "complete",
    "supportedVersions": ["2026-07-28"],
    "capabilities": {
      "tools": {
        "listChanged": true
      },
      "resources": {}
    },
    "_meta": {
      "io.modelcontextprotocol/serverInfo": {
        "name": "example-server",
        "version": "1.0.0"
      }
    },
    "ttlMs": 3600000,
    "cacheScope": "public"
  }
}
```

#### Understanding the Discovery Exchange

The `_meta` fields and the discovery response together serve several purposes:

1. **Protocol Version Selection**: The `io.modelcontextprotocol/protocolVersion` field declares the version the client is speaking on this request, and `supportedVersions` in the response lists the versions the server accepts. If a server does not support the requested version, it rejects the request with an `UnsupportedProtocolVersionError` listing the versions it does support, and the client retries with a mutually supported version.

2. **Capability Discovery**: The client declares its capabilities in `io.modelcontextprotocol/clientCapabilities` on every request, and the server returns its own `capabilities` object from `server/discover`. This tells each party which [primitives](#primitives) the other can handle (tools, resources, and prompts on the server, elicitation on the client) and whether change [notifications](#notifications) are available, so each party can avoid unsupported operations.

3. **Identity Exchange**: The `io.modelcontextprotocol/clientInfo` field in the request's `_meta` and the `io.modelcontextprotocol/serverInfo` field in the result's `_meta` provide identification and versioning information for display, logging, and debugging.

In this example, the exchange demonstrates how MCP capabilities are declared:

**Client Capabilities**:

* `"elicitation": {}` - The client declares it can gather additional input from the user when the server requests it

**Server Capabilities**:

* `"tools": {"listChanged": true}` - The server supports the tools primitive and can honor a `toolsListChanged` filter in [`subscriptions/listen`](/specification/2026-07-28/basic/patterns/subscriptions). Clients that request this filter receive `notifications/tools/list_changed` when the tool list changes.
* `"resources": {}` - The server also supports the resources primitive (can handle `resources/list` and `resources/read` methods)
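When reading these capabilities from raw JSON, note that an empty object such as `"resources": {}` still means "supported". A minimal sketch, with hypothetical helper names, applied to the capabilities from the discovery response:

```python
capabilities = {"tools": {"listChanged": True}, "resources": {}}


def supports(caps: dict, primitive: str) -> bool:
    """Hypothetical helper: the presence of the key signals support."""
    # An empty dict is falsy in Python, so test membership, not truthiness.
    return primitive in caps


def announces_list_changes(caps: dict, primitive: str) -> bool:
    """Hypothetical helper: is the listChanged flag set for this primitive?"""
    return bool(caps.get(primitive, {}).get("listChanged"))


print(supports(capabilities, "resources"))  # True
print(supports(capabilities, "prompts"))  # False
print(announces_list_changes(capabilities, "tools"))  # True
```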

Calling `server/discover` is optional. Because every request carries the same `_meta` fields, a client is free to send any request directly and handle a version error if one comes back. Discovery is a convenient way to fetch the server's identity, capabilities, and supported versions in a single request.
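The "send first, recover from a version error" path can be sketched as follows. As an assumption, the error is modeled as a Python exception with a `supported` attribute, whereas on the wire it is a JSON-RPC error whose shape the specification defines. `fake_server`, `send_with_retry`, and the `2099-01-01` version are hypothetical.

```python
import itertools

VERSION_KEY = "io.modelcontextprotocol/protocolVersion"
_ids = itertools.count(1)


class UnsupportedProtocolVersionError(Exception):
    """Assumed in-process model of the protocol error."""

    def __init__(self, supported: list) -> None:
        super().__init__(f"supported versions: {supported}")
        self.supported = supported


def fake_server(request: dict) -> dict:
    """Hypothetical server that accepts a single protocol version."""
    supported = ["2026-07-28"]
    if request["params"]["_meta"][VERSION_KEY] not in supported:
        raise UnsupportedProtocolVersionError(supported)
    return {"resultType": "complete"}


def send_with_retry(send, method: str, client_versions: list) -> tuple:
    """Try the preferred version, then retry once with a shared version."""

    def attempt(version: str) -> tuple:
        meta = {VERSION_KEY: version, "io.modelcontextprotocol/clientCapabilities": {}}
        request = {"jsonrpc": "2.0", "id": next(_ids), "method": method, "params": {"_meta": meta}}
        return version, send(request)

    try:
        return attempt(client_versions[0])
    except UnsupportedProtocolVersionError as error:
        shared = [v for v in client_versions if v in error.supported]
        if not shared:
            raise  # No mutually supported version exists
        return attempt(shared[0])


# Versions are listed in order of preference; the first one is a placeholder.
version, result = send_with_retry(fake_server, "tools/list", ["2099-01-01", "2026-07-28"])
print(version)  # 2026-07-28
```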

#### How This Works in AI Applications

The AI application's MCP client manager connects to configured servers and stores their discovered capabilities for later use. The application uses this information to determine which servers can provide specific types of functionality (tools, resources, prompts) and whether they support real-time updates. In the Python SDK, discovery happens while the client connects. The results are then available on the client object.

```python Pseudo-code for AI application discovery theme={null}
# Pseudo Code
async with Client(stdio_client(server_config)) as client:
    if client.server_capabilities.tools:
        app.register_mcp_server(client, supports_tools=True)
    app.set_server_ready(client)
```

**2. Tool Discovery (Primitives)**

The client discovers available tools by sending a `tools/list` request. The response tells the client which tools the server offers and what arguments they accept before it attempts to use them.

```json Tools List Request theme={null}
{
  "jsonrpc": "2.0",
  "id": 2,
  "method": "tools/list",
  "params": {
    "_meta": {
      "io.modelcontextprotocol/protocolVersion": "2026-07-28",
      "io.modelcontextprotocol/clientInfo": {
        "name": "example-client",
        "version": "1.0.0"
      },
      "io.modelcontextprotocol/clientCapabilities": {
        "elicitation": {}
      }
    }
  }
}
```

```json Tools List Response theme={null}
{
  "jsonrpc": "2.0",
  "id": 2,
  "result": {
    "resultType": "complete",
    "tools": [
      {
        "name": "calculator_arithmetic",
        "title": "Calculator",
        "description": "Perform mathematical calculations including basic arithmetic, trigonometric functions, and algebraic operations",
        "inputSchema": {
          "type": "object",
          "properties": {
            "expression": {
              "type": "string",
              "description": "Mathematical expression to evaluate (e.g., '2 + 3 * 4', 'sin(30)', 'sqrt(16)')"
            }
          },
          "required": ["expression"]
        }
      },
      {
        "name": "weather_current",
        "title": "Weather Information",
        "description": "Get current weather information for any location worldwide",
        "inputSchema": {
          "type": "object",
          "properties": {
            "location": {
              "type": "string",
              "description": "City name, address, or coordinates (latitude,longitude)"
            },
            "units": {
              "type": "string",
              "enum": ["metric", "imperial", "kelvin"],
              "description": "Temperature units to use in response",
              "default": "metric"
            }
          },
          "required": ["location"]
        }
      }
    ],
    "ttlMs": 300000,
    "cacheScope": "public",
    "_meta": {
      "io.modelcontextprotocol/serverInfo": {
        "name": "example-server",
        "version": "1.0.0"
      }
    }
  }
}
```

#### Understanding the Tool Discovery Request

The `tools/list` request needs no parameters beyond the standard `_meta` fields that accompany every MCP request. It also accepts an optional `cursor` parameter for [pagination](/specification/2026-07-28/server/utilities/pagination), which the example above omits.
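A client that needs the complete list follows cursors until none remain. This minimal sketch assumes the response names the next page in a `nextCursor` field (see the pagination specification). The page data, the `page-2` cursor, and both functions are hypothetical.

```python
from typing import Callable, Optional

# Hypothetical server data: two pages keyed by cursor.
PAGES = {
    None: {"tools": [{"name": "calculator_arithmetic"}], "nextCursor": "page-2"},
    "page-2": {"tools": [{"name": "weather_current"}]},
}


def fake_tools_list(cursor: Optional[str]) -> dict:
    """Stands in for sending tools/list with an optional cursor."""
    return PAGES[cursor]


def list_all_tools(fetch_page: Callable[[Optional[str]], dict]) -> list:
    """Collect tools across pages, passing each cursor back unchanged."""
    tools, cursor = [], None
    while True:
        page = fetch_page(cursor)
        tools.extend(page["tools"])
        cursor = page.get("nextCursor")  # Assumed field name
        if cursor is None:  # No cursor means this was the last page
            return tools


names = [tool["name"] for tool in list_all_tools(fake_tools_list)]
print(names)  # ['calculator_arithmetic', 'weather_current']
```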

#### Understanding the Tool Discovery Response

The response contains a `tools` array with one metadata object per available tool, so a single server can expose multiple tools, each with its own name, description, and input schema.

Each tool object in the response includes several key fields:

* **`name`**: A unique identifier for the tool within the server's namespace. This serves as the primary key for tool execution and should follow a clear naming pattern (e.g., `calculator_arithmetic` rather than just `calculate`)
* **`title`**: A human-readable display name for the tool that clients can show to users
* **`description`**: Detailed explanation of what the tool does and when to use it
* **`inputSchema`**: A JSON Schema that defines the expected input parameters, enabling type validation and providing clear documentation about required and optional parameters

The result is marked `"resultType": "complete"` and carries two caching fields. `ttlMs` is a freshness hint in milliseconds, so this tool list can be cached for five minutes. `cacheScope` indicates who may reuse the response. The specification's [caching utility](/specification/2026-07-28/server/utilities/caching) defines the full rules.
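A client can honor `ttlMs` with a small expiry check (300,000 ms is 300 seconds, or five minutes). In this minimal sketch, `TtlCache` is hypothetical and `cacheScope` is ignored, which a shared cache could not do.

```python
import time
from typing import Callable, Optional


class TtlCache:
    """Hypothetical single-client cache driven by the ttlMs hint."""

    def __init__(self, clock: Callable[[], float] = time.monotonic) -> None:
        self._clock = clock  # Returns seconds; injectable for testing
        self._entries = {}

    def put(self, key: str, result: dict) -> None:
        ttl_seconds = result["ttlMs"] / 1000
        self._entries[key] = (self._clock() + ttl_seconds, result)

    def get(self, key: str) -> Optional[dict]:
        entry = self._entries.get(key)
        if entry is None:
            return None
        expires_at, result = entry
        if self._clock() >= expires_at:
            del self._entries[key]  # Stale: the caller should fetch again
            return None
        return result


now = [0.0]  # Fake clock, advanced by hand
cache = TtlCache(clock=lambda: now[0])
cache.put("tools/list", {"tools": [], "ttlMs": 300000})
now[0] = 299.0
fresh = cache.get("tools/list")  # Still within the five-minute window
now[0] = 300.0
stale = cache.get("tools/list")  # None
```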

#### How This Works in AI Applications

The AI application fetches available tools from all connected MCP servers and combines them into a unified tool registry that the language model can access. This allows the LLM to understand what actions it can perform and to generate the appropriate tool calls during conversations.

```python Pseudo-code for AI application tool discovery theme={null}
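# Pseudo-code using MCP Python SDK patterns
# `app` and `conversation` are hypothetical host-application objects
async def register_tools(app, conversation):
    available_tools = []
    for client in app.mcp_clients():  # One client per server connection
        tools_response = await client.list_tools()
        available_tools.extend(tools_response.tools)
    conversation.register_available_tools(available_tools)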
```

Clients that federate many servers can use [progressive tool discovery](/docs/2026-07-28/develop/clients/client-best-practices#progressive-tool-discovery) rather than loading every tool upfront.
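Tool names are unique only within a server's namespace, so a unified registry may see the same name twice. One possible approach, sketched below, prefixes each name with its server and remembers the mapping for later routing. `ToolRegistry`, the `__` separator, and the server and tool names are hypothetical choices, not part of the protocol.

```python
class ToolRegistry:
    """Hypothetical registry that merges tools from several servers."""

    def __init__(self) -> None:
        self.tools = []  # Definitions exposed to the model
        self._routes = {}  # Exposed name -> (server, original tool name)

    def add_server(self, server: str, tools: list) -> None:
        for tool in tools:
            exposed = f"{server}__{tool['name']}"  # Assumed naming scheme
            self._routes[exposed] = (server, tool["name"])
            self.tools.append({**tool, "name": exposed})

    def resolve(self, exposed: str) -> tuple:
        # tools/call must use the original name that the server advertised.
        return self._routes[exposed]


registry = ToolRegistry()
registry.add_server("files", [{"name": "search"}])
registry.add_server("database", [{"name": "search"}])
print(registry.resolve("database__search"))  # ('database', 'search')
```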

**3. Tool Execution (Primitives)**

The client can now execute a tool using the `tools/call` method. This demonstrates how MCP primitives are used in practice: after discovering available tools, the client can invoke them with appropriate arguments.

#### Understanding the Tool Execution Request

The `tools/call` request names the tool to run and supplies arguments that conform to the tool's `inputSchema`. Note that it uses the exact tool name from the `tools/list` response (`weather_current`) rather than a simplified name:

```json Tool Call Request theme={null}
{
  "jsonrpc": "2.0",
  "id": 3,
  "method": "tools/call",
  "params": {
    "name": "weather_current",
    "arguments": {
      "location": "San Francisco",
      "units": "imperial"
    },
    "_meta": {
      "io.modelcontextprotocol/protocolVersion": "2026-07-28",
      "io.modelcontextprotocol/clientInfo": {
        "name": "example-client",
        "version": "1.0.0"
      },
      "io.modelcontextprotocol/clientCapabilities": {
        "elicitation": {}
      }
    }
  }
}
```

```json Tool Call Response theme={null}
{
  "jsonrpc": "2.0",
  "id": 3,
  "result": {
    "resultType": "complete",
    "content": [
      {
        "type": "text",
        "text": "Current weather in San Francisco: 68°F, partly cloudy with light winds from the west at 8 mph. Humidity: 65%"
      }
    ],
    "_meta": {
      "io.modelcontextprotocol/serverInfo": {
        "name": "example-server",
        "version": "1.0.0"
      }
    }
  }
}
```

#### Key Elements of Tool Execution

The request structure includes several important components:

1. **`name`**: Must exactly match the tool name from the `tools/list` response (`weather_current`) so that the server can identify which tool to execute.

2. **`arguments`**: Contains the input parameters as defined by the tool's `inputSchema`. In this example:
   * `location`: "San Francisco" (required parameter)
   * `units`: "imperial" (optional parameter, defaults to "metric" if not specified)

3. **`_meta`**: Carries the standard per-request fields: the protocol version and client capabilities that every MCP request must include, plus the client's identity, which clients should include unless configured not to.

4. **JSON-RPC Structure**: Uses the standard JSON-RPC 2.0 format with a unique `id` for request-response correlation.
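Because `arguments` is described by `inputSchema`, it can be checked before the call is made. The hypothetical `check_arguments` helper below covers only the constraints this schema places on arguments (`required`, string `type`, and `enum`). It is a sketch, and a full JSON Schema validator is the better choice in practice.

```python
# Trimmed copy of the weather_current inputSchema.
input_schema = {
    "type": "object",
    "properties": {
        "location": {"type": "string"},
        "units": {"type": "string", "enum": ["metric", "imperial", "kelvin"]},
    },
    "required": ["location"],
}


def check_arguments(schema: dict, arguments: dict) -> list:
    """Hypothetical helper: return the problems found (small JSON Schema subset)."""
    problems = [
        f"missing required argument: {name}"
        for name in schema.get("required", [])
        if name not in arguments
    ]
    for name, value in arguments.items():
        spec = schema.get("properties", {}).get(name, {})
        if spec.get("type") == "string" and not isinstance(value, str):
            problems.append(f"{name} must be a string")
        if "enum" in spec and value not in spec["enum"]:
            problems.append(f"{name} must be one of {spec['enum']}")
    return problems


print(check_arguments(input_schema, {"location": "San Francisco", "units": "imperial"}))  # []
print(len(check_arguments(input_schema, {"units": "rankine"})))  # 2
```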

#### Understanding the Tool Execution Response

The response demonstrates MCP's flexible content system:

1. **`content` Array**: Tool responses return an array of content objects, allowing for rich, multi-format responses (text, images, resources, etc.)

2. **Content Types**: Each content object has a `type` field. In this example, `"type": "text"` indicates [text content](/specification/2026-07-28/server/tools#text-content). Tool results can also contain [images](/specification/2026-07-28/server/tools#image-content) (`image`), [audio](/specification/2026-07-28/server/tools#audio-content) (`audio`), [resource links](/specification/2026-07-28/server/tools#resource-links) (`resource_link`), and [embedded resources](/specification/2026-07-28/server/tools#embedded-resources) (`resource`). Not every model accepts all of these types, so clients may need to handle content that their model does not support.

3. **Structured Content** (optional): Tools can also return [structured content](/specification/2026-07-28/server/tools#structured-content), a JSON value in the `structuredContent` field of the result. The tool in this example returns only text.

This execution pattern allows AI applications to dynamically invoke server functionality and receive responses that can be integrated into conversations with language models.
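Since not every model accepts every content type, a client may need a fallback. The sketch below flattens a `content` array for a text-only model. `to_plain_text`, the placeholder strings, and the sample items are hypothetical, and the `uri`, `data`, and `mimeType` fields are assumed from the linked specification sections.

```python
def to_plain_text(content: list) -> str:
    """Hypothetical helper: render tool result content for a text-only model."""
    parts = []
    for item in content:
        kind = item["type"]
        if kind == "text":
            parts.append(item["text"])
        elif kind == "resource_link":
            parts.append(f"[resource: {item['uri']}]")  # Assumed field name
        else:
            # Leave a visible marker instead of silently dropping content.
            parts.append(f"[unsupported content: {kind}]")
    return "\n".join(parts)


rendered = to_plain_text([
    {"type": "text", "text": "Current weather in San Francisco: 68°F"},
    {"type": "image", "data": "", "mimeType": "image/png"},
])
```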

#### How This Works in AI Applications

When the language model decides to use a tool during a conversation, the AI application intercepts the tool call, routes it to the appropriate MCP server for execution, and returns the results to the LLM as part of the conversation flow. This enables the LLM to access real-time data and perform actions in external systems.

```python theme={null}
# Pseudo-code for AI application tool execution
async def handle_tool_call(conversation, tool_name, arguments):
    client = app.find_mcp_client_for_tool(tool_name)
    result = await client.call_tool(tool_name, arguments)
    conversation.add_tool_result(result.content)
```

**4. Real-time Updates (Notifications)**

MCP supports real-time notifications, which let servers inform clients about changes without waiting to be polled. This step shows how a client subscribes to tool list changes and reacts to them.

#### Subscribing to Changes

Change notifications are opt-in. To receive them, the client opens a long-lived notification stream by sending a [`subscriptions/listen`](/specification/2026-07-28/basic/patterns/subscriptions) request with a `notifications` filter naming the event types it wants. Here the client asks for tool list changes:

```json Listen Request theme={null}
{
  "jsonrpc": "2.0",
  "id": 4,
  "method": "subscriptions/listen",
  "params": {
    "_meta": {
      "io.modelcontextprotocol/protocolVersion": "2026-07-28",
      "io.modelcontextprotocol/clientInfo": {
        "name": "example-client",
        "version": "1.0.0"
      },
      "io.modelcontextprotocol/clientCapabilities": {
        "elicitation": {}
      }
    },
    "notifications": {
      "toolsListChanged": true
    }
  }
}
```

Every client request carries the `io.modelcontextprotocol/protocolVersion` and `io.modelcontextprotocol/clientCapabilities` fields in `_meta`, and normally `io.modelcontextprotocol/clientInfo` as well, so the server can identify the client without relying on connection state.

The server acknowledges the subscription with `notifications/subscriptions/acknowledged`, which is the first message carrying that subscription's ID in `_meta` (the server sends no other notification for that subscription before it). Its `notifications` field reflects the subset of the requested filter the server agreed to honor, with unsupported notification types omitted:

```json Acknowledgment theme={null}
{
  "jsonrpc": "2.0",
  "method": "notifications/subscriptions/acknowledged",
  "params": {
    "_meta": {
      "io.modelcontextprotocol/subscriptionId": 4
    },
    "notifications": {
      "toolsListChanged": true
    }
  }
}
```
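Because the acknowledgment may cover only part of the requested filter, a client can compare the two to learn which changes it must detect some other way, such as by polling. In this minimal sketch, `unhonored` is a hypothetical helper and `exampleChanged` is a made-up filter key that stands in for an unsupported type.

```python
def unhonored(requested: dict, acknowledgment: dict) -> set:
    """Hypothetical helper: requested types that the server did not accept."""
    honored = acknowledgment["params"].get("notifications", {})
    return {key for key, wanted in requested.items() if wanted and not honored.get(key)}


requested = {"toolsListChanged": True, "exampleChanged": True}  # Second key is made up
acknowledgment = {
    "jsonrpc": "2.0",
    "method": "notifications/subscriptions/acknowledged",
    "params": {
        "_meta": {"io.modelcontextprotocol/subscriptionId": 4},
        "notifications": {"toolsListChanged": True},
    },
}
print(unhonored(requested, acknowledgment))  # {'exampleChanged'}
```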

#### Understanding Tool List Change Notifications

After the acknowledgment, when the server's available tools change (for example, when new functionality becomes available, existing tools are modified, or tools become temporarily unavailable), the server delivers a notification on that stream:

```json Notification theme={null}
{
  "jsonrpc": "2.0",
  "method": "notifications/tools/list_changed",
  "params": {
    "_meta": {
      "io.modelcontextprotocol/subscriptionId": 4
    }
  }
}
```

#### Key Features of MCP Notifications

1. **No Response Required**: Notice there's no `id` field in the notification. This follows JSON-RPC 2.0 notification semantics where no response is expected or sent.

2. **Opt-In**: This notification is sent only to clients that requested `"toolsListChanged": true` in their `subscriptions/listen` filter, and it is available only from servers that declared `"listChanged": true` in their tools capability (as shown in Step 1).

3. **Subscription-ID Tagging**: Every notification on the stream carries `io.modelcontextprotocol/subscriptionId` in `_meta`. The value is the JSON-RPC ID of the `subscriptions/listen` request that opened the stream (`4` in this example), so clients can correlate each notification with the subscription that produced it.

4. **Event-Driven**: The server decides when to send notifications based on changes to its internal state.

5. **Best Effort**: There is no guarantee that every notification will be sent or received, particularly across transport reconnects. Clients should also poll periodically to keep results fresh.
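Subscription-ID tagging lets a client route each notification to the code that opened the matching stream. A minimal sketch follows. `NotificationRouter` is hypothetical, and ignoring unknown IDs is a design choice assumed here.

```python
from typing import Callable

SUBSCRIPTION_KEY = "io.modelcontextprotocol/subscriptionId"


class NotificationRouter:
    """Hypothetical client-side dispatcher keyed by subscription ID."""

    def __init__(self) -> None:
        self._handlers = {}

    def register(self, listen_request_id: int, handler: Callable[[str], None]) -> None:
        # The subscription ID is the id of the subscriptions/listen request.
        self._handlers[listen_request_id] = handler

    def dispatch(self, notification: dict) -> bool:
        meta = notification.get("params", {}).get("_meta", {})
        handler = self._handlers.get(meta.get(SUBSCRIPTION_KEY))
        if handler is None:
            return False  # Assumption: unknown subscriptions are ignored
        handler(notification["method"])
        return True  # Nothing is sent back, since notifications expect no response


seen = []
router = NotificationRouter()
router.register(4, seen.append)
router.dispatch({
    "jsonrpc": "2.0",
    "method": "notifications/tools/list_changed",
    "params": {"_meta": {SUBSCRIPTION_KEY: 4}},
})
print(seen)  # ['notifications/tools/list_changed']
```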

#### Client Response to Notifications

Upon receiving this notification, the client typically reacts by requesting the updated tool list. This creates a refresh cycle that keeps the client's understanding of available tools current:

```json Request theme={null}
{
  "jsonrpc": "2.0",
  "id": 5,
  "method": "tools/list",
  "params": {
    "_meta": {
      "io.modelcontextprotocol/protocolVersion": "2026-07-28",
      "io.modelcontextprotocol/clientInfo": {
        "name": "example-client",
        "version": "1.0.0"
      },
      "io.modelcontextprotocol/clientCapabilities": {
        "elicitation": {}
      }
    }
  }
}
```

#### Why Notifications Matter

Notifications matter for several reasons:

1. **Dynamic Environments**: Tools may come and go based on server state, external dependencies, or user permissions
2. **Efficiency**: Clients are notified when updates occur, so they can poll less often
3. **Consistency**: Helps clients keep their view of available server capabilities up to date
4. **Real-time Collaboration**: Enables responsive AI applications that can adapt to changing contexts

This notification pattern extends beyond tools to other MCP primitives, such as resources and prompts.
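Since delivery is best effort, one reasonable design refreshes on a notification or after a quiet period, whichever comes first. This is a minimal sketch: `keep_fresh` and its parameters are hypothetical, an `asyncio.Queue` stands in for the notification stream, and the loop is bounded only so the demo terminates.

```python
import asyncio


async def keep_fresh(notifications: asyncio.Queue, refresh, poll_seconds: float, rounds: int) -> None:
    """Hypothetical loop: refresh on notification, or poll after a timeout."""
    for _ in range(rounds):
        try:
            await asyncio.wait_for(notifications.get(), timeout=poll_seconds)
            reason = "notification"
        except asyncio.TimeoutError:
            reason = "poll"  # Covers notifications lost in transit
        await refresh(reason)


async def demo() -> list:
    reasons = []

    async def refresh(reason: str) -> None:
        reasons.append(reason)  # A real client would call tools/list here

    stream = asyncio.Queue()  # Assumption: stands in for the listen stream
    stream.put_nowait({"method": "notifications/tools/list_changed"})
    await keep_fresh(stream, refresh, poll_seconds=0.05, rounds=2)
    return reasons


reasons = asyncio.run(demo())
print(reasons)  # ['notification', 'poll']
```

Notifications keep latency low in the common case, so the polling interval can be long.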

#### How This Works in AI Applications

The AI application keeps a notification stream open for the changes it cares about. When a notification arrives, the application refreshes its tool registry and updates the LLM's available capabilities. This helps ongoing conversations work with a current set of tools and lets the LLM adapt to new functionality as it becomes available.

```python theme={null}
# Pseudo-code for AI application notification handling
async def follow_tool_changes(client):
    async with client.listen(tools_list_changed=True) as sub:
        async for _event in sub:
            tools_response = await client.list_tools()
            app.update_available_tools(client, tools_response.tools)
            if app.conversation.is_active():
                app.conversation.notify_llm_of_new_capabilities()
```