# Understanding MCP clients
Source: https://modelcontextprotocol.io/docs/2026-07-28/learn/client-concepts

Host applications instantiate MCP clients to communicate with particular MCP servers. The host application, such as Claude.ai or an IDE, manages the overall user experience and coordinates multiple clients. Each client communicates directly with exactly one server.

The distinction matters: the *host* is the application users interact with, while *clients* are the protocol-level components that connect it to servers.
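
A minimal sketch of this one-to-many, one-to-one arrangement might look like the following. The `Host` and `Client` classes, the `client_for` method, and the `calendar-server` name are hypothetical and do not come from any SDK; transport and message handling are left out.

```python
from dataclasses import dataclass, field


@dataclass
class Client:
    """Hypothetical protocol-level component bound to exactly one server."""

    server_name: str


@dataclass
class Host:
    """Hypothetical host application that coordinates many clients."""

    clients: dict[str, Client] = field(default_factory=dict)

    def client_for(self, server_name: str) -> Client:
        # Create a client on first use, then reuse it for the same server.
        if server_name not in self.clients:
            self.clients[server_name] = Client(server_name)
        return self.clients[server_name]


host = Host()
travel = host.client_for("travel-server")
calendar = host.client_for("calendar-server")  # hypothetical second server
```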

## Core Client Features

In addition to consuming context from servers, clients can offer features to servers, such as [elicitation](/specification/2026-07-28/client/elicitation). These features let server authors build richer interactions.

### Elicitation

Elicitation lets servers request specific information from users while handling a request. For example, a travel booking server may ask for the user's seat preference, room type, or contact number to finalize a booking.

#### Overview

Elicitation gives servers a structured way to gather information on demand. Instead of requiring every input up front or failing when data is missing, a server can ask the user for the specific inputs it needs and finish the operation once they arrive.

Elicitation supports two modes:

* **Form mode**: The server asks the client to collect structured data from the user. The request includes a schema that the client uses to build an input form and validate the response.
* **URL mode**: The server provides a URL for the user to open. The interaction happens out of band and its data never passes through the client, which makes this mode suitable for sensitive flows such as credential entry or third-party OAuth authorization.
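
The two modes can be contrasted by sketching the `elicitation/create` request each one might produce. The form fields (`mode`, `message`, `requestedSchema`) match the JSON example on this page. The `"url"` mode value and the `url` field name are assumptions, the specification may require further fields, and the helper names and example URL are hypothetical.

```python
def form_elicitation(message: str, schema: dict) -> dict:
    """Hypothetical helper: ask the client to collect data matching `schema`."""
    return {
        "method": "elicitation/create",
        "params": {"mode": "form", "message": message, "requestedSchema": schema},
    }


def url_elicitation(message: str, url: str) -> dict:
    """Hypothetical helper: ask the client to offer a URL to the user."""
    # Assumption: mode "url" with a `url` field. No schema is sent, because
    # the data is entered out of band and never reaches the client.
    return {
        "method": "elicitation/create",
        "params": {"mode": "url", "message": message, "url": url},
    }


seat = form_elicitation(
    "Which seat do you prefer?",
    {"type": "object", "properties": {"seatPreference": {"type": "string"}}},
)
login = url_elicitation(
    "Authorize access to your airline account.",
    "https://example.com/authorize",  # placeholder URL
)
```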

Elicitation follows the [Multi Round-Trip Requests](/specification/2026-07-28/basic/patterns/mrtr) (MRTR) pattern. When a server needs user input while processing a request such as `tools/call`, it responds with an `InputRequiredResult` whose `inputRequests` field carries one or more `elicitation/create` requests. The client gathers the input and retries the original request, attaching the collected `inputResponses` and echoing back any `requestState` the server included.
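
On the server side, wrapping several requests into one `InputRequiredResult` could be sketched as follows. The field names follow the JSON example on this page, while the `input_required` helper and the `seat` and `room` keys are hypothetical. The result's `_meta` is omitted for brevity.

```python
from typing import Optional


def input_required(requests: dict, request_state: Optional[str] = None) -> dict:
    """Hypothetical helper: `requests` maps a server-chosen key to elicitation params."""
    result = {
        "resultType": "input_required",
        "inputRequests": {
            key: {"method": "elicitation/create", "params": params}
            for key, params in requests.items()
        },
    }
    # Include requestState only when the server has something for the client to echo.
    if request_state is not None:
        result["requestState"] = request_state
    return result


def text_form(message: str, name: str) -> dict:
    """Hypothetical helper: a form with a single string field."""
    schema = {"type": "object", "properties": {name: {"type": "string"}}}
    return {"mode": "form", "message": message, "requestedSchema": schema}


result = input_required(
    {
        "seat": text_form("Preferred seat?", "seatPreference"),
        "room": text_form("Preferred room?", "roomType"),
    },
    request_state="opaque-string-from-the-server",
)
```

The keys let the server match each entry in `inputResponses` to the question it asked.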

Clients declare the modes they support in the `elicitation` capability, sent with each request under `io.modelcontextprotocol/clientCapabilities` in `_meta`. Servers must not use a mode the client did not declare. An empty object (`{}`) declares form mode only, while `{ "form": {}, "url": {} }` declares both.
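
A server might read that declaration roughly like this. The `supported_modes` function is hypothetical, and it assumes that a request without an `elicitation` capability supports neither mode.

```python
CAPABILITIES_KEY = "io.modelcontextprotocol/clientCapabilities"


def supported_modes(request: dict) -> set[str]:
    """Hypothetical helper: elicitation modes declared by this request."""
    meta = request.get("params", {}).get("_meta", {})
    capabilities = meta.get(CAPABILITIES_KEY, {})
    if "elicitation" not in capabilities:
        return set()  # assumption: no capability means no elicitation
    elicitation = capabilities["elicitation"]
    if not elicitation:
        return {"form"}  # an empty object declares form mode only
    return {mode for mode in ("form", "url") if mode in elicitation}


def request_with(capabilities: dict) -> dict:
    """Hypothetical helper: a bare request carrying the given capabilities."""
    return {"params": {"_meta": {CAPABILITIES_KEY: capabilities}}}


form_only = supported_modes(request_with({"elicitation": {}}))
both = supported_modes(request_with({"elicitation": {"form": {}, "url": {}}}))
```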

**Elicitation flow:**

```mermaid theme={null}
sequenceDiagram
    participant User
    participant Client
    participant Server

    Client->>Server: tools/call (id: 1)
    Note over Server: Server needs more information
    Server-->>Client: InputRequiredResult with elicitation/create request

    Note over Client,User: Human interaction
    Client->>User: Present elicitation UI
    User-->>Client: Provide requested information

    Note over Client,Server: Retry request with user input
    Client->>Server: tools/call (id: 2, inputResponses)

    Note over Server: Continue processing with new information
    Server-->>Client: Final result
```

The server asks for specific data only when it needs it, the user answers through the client's UI, and the server completes the retried request with that input.
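
From the client's side, the flow can be sketched as a loop that retries until the result no longer asks for input. The `send` and `ask_user` callbacks, the `max_rounds` limit, and `fake_server` are all hypothetical stand-ins; `_meta` and JSON-RPC error handling are left out.

```python
from itertools import count


def call_with_input(send, ask_user, method: str, params: dict, max_rounds: int = 5) -> dict:
    """Hypothetical client loop: send, gather input, retry with a new id."""
    ids = count(1)
    current = dict(params)
    for _ in range(max_rounds):  # assumed cap so a server cannot loop forever
        request = {"jsonrpc": "2.0", "id": next(ids), "method": method, "params": current}
        result = send(request)["result"]
        if result["resultType"] != "input_required":
            return result
        # Rebuild from the original params and attach this round's answers.
        current = dict(params)
        current["inputResponses"] = {
            key: ask_user(entry["params"])
            for key, entry in result.get("inputRequests", {}).items()
        }
        if "requestState" in result:
            current["requestState"] = result["requestState"]  # echoed unchanged
    raise RuntimeError("server still requires input after max_rounds attempts")


def fake_server(request: dict) -> dict:
    """Hypothetical server: asks once, then completes."""
    if "inputResponses" not in request["params"]:
        schema = {"type": "object", "properties": {"confirmBooking": {"type": "boolean"}}}
        form = {"mode": "form", "message": "Confirm?", "requestedSchema": schema}
        result = {
            "resultType": "input_required",
            "inputRequests": {"confirm": {"method": "elicitation/create", "params": form}},
            "requestState": "state-1",
        }
    else:
        result = {"resultType": "complete", "content": [{"type": "text", "text": "done"}]}
    return {"jsonrpc": "2.0", "id": request["id"], "result": result}


final = call_with_input(
    fake_server,
    lambda form: {"action": "accept", "content": {"confirmBooking": True}},
    "tools/call",
    {"name": "bookVacation", "arguments": {}},
)
```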

**Elicitation example:**

The following messages build on the [travel planning scenario](/docs/2026-07-28/learn/server-concepts#the-complete-flow). The client calls the `bookVacation` tool:

```json theme={null}
{
  "jsonrpc": "2.0",
  "id": 1,
  "method": "tools/call",
  "params": {
    "name": "bookVacation",
    "arguments": {
      "outboundFlight": "EX101",
      "returnFlight": "EX102",
      "hotelId": "beachfront-hotel"
    },
    "_meta": {
      "io.modelcontextprotocol/protocolVersion": "2026-07-28",
      "io.modelcontextprotocol/clientInfo": {
        "name": "example-client",
        "version": "1.0.0"
      },
      "io.modelcontextprotocol/clientCapabilities": {
        "elicitation": {}
      }
    }
  }
}
```

The server needs the user to confirm the booking, so it responds with an `InputRequiredResult`. Its `resultType` of `"input_required"` indicates that the client must provide additional input before the server can complete the request:

```json theme={null}
{
  "jsonrpc": "2.0",
  "id": 1,
  "result": {
    "resultType": "input_required",
    "inputRequests": {
      "bookingConfirmation": {
        "method": "elicitation/create",
        "params": {
          "mode": "form",
          "message": "Please confirm your Barcelona vacation booking: flights June 15-22, beachfront hotel, total $3,000.",
          "requestedSchema": {
            "type": "object",
            "properties": {
              "confirmBooking": {
                "type": "boolean",
                "description": "Confirm the booking (Flights + Hotel = $3,000)"
              },
              "seatPreference": {
                "type": "string",
                "enum": ["window", "aisle", "no preference"],
                "description": "Preferred seat type for flights"
              },
              "roomType": {
                "type": "string",
                "enum": ["sea view", "city view", "garden view"],
                "description": "Preferred room type at hotel"
              },
              "travelInsurance": {
                "type": "boolean",
                "default": false,
                "description": "Add travel insurance ($150)"
              }
            },
            "required": ["confirmBooking"]
          }
        }
      }
    },
    "requestState": "opaque-string-from-the-server",
    "_meta": {
      "io.modelcontextprotocol/serverInfo": {
        "name": "travel-server",
        "version": "1.0.0"
      }
    }
  }
}
```
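
A client could turn a `requestedSchema` like this one into form controls with a simple mapping. The `form_fields` function and its choice of controls are assumptions for illustration: enums become dropdowns, booleans become checkboxes, and anything else becomes a text field.

```python
def form_fields(schema: dict) -> list[dict]:
    """Hypothetical helper: describe one UI control per schema property."""
    required = set(schema.get("required", []))
    fields = []
    for name, prop in schema["properties"].items():
        # Assumed mapping from schema shape to control type.
        if "enum" in prop:
            control = "dropdown"
        elif prop["type"] == "boolean":
            control = "checkbox"
        else:
            control = "text"
        fields.append({
            "name": name,
            "control": control,
            "label": prop.get("description", name),
            "options": prop.get("enum", []),
            "default": prop.get("default"),
            "required": name in required,
        })
    return fields


fields = form_fields({
    "type": "object",
    "properties": {
        "confirmBooking": {"type": "boolean"},
        "seatPreference": {"type": "string", "enum": ["window", "aisle", "no preference"]},
        "travelInsurance": {"type": "boolean", "default": False},
    },
    "required": ["confirmBooking"],
})
```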

After the user fills in the form, the client retries the call with a new `id`. The retry carries the user's answers in `inputResponses`, under the same `bookingConfirmation` key as the server's request, and the exact `requestState` value from the result:

```json theme={null}
{
  "jsonrpc": "2.0",
  "id": 2,
  "method": "tools/call",
  "params": {
    "name": "bookVacation",
    "arguments": {
      "outboundFlight": "EX101",
      "returnFlight": "EX102",
      "hotelId": "beachfront-hotel"
    },
    "inputResponses": {
      "bookingConfirmation": {
        "action": "accept",
        "content": {
          "confirmBooking": true,
          "seatPreference": "window",
          "roomType": "sea view",
          "travelInsurance": false
        }
      }
    },
    "requestState": "opaque-string-from-the-server",
    "_meta": {
      "io.modelcontextprotocol/protocolVersion": "2026-07-28",
      "io.modelcontextprotocol/clientInfo": {
        "name": "example-client",
        "version": "1.0.0"
      },
      "io.modelcontextprotocol/clientCapabilities": {
        "elicitation": {}
      }
    }
  }
}
```
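
The three rules for a retry (a new `id`, matching keys, and an unchanged `requestState`) could be checked in a client's test suite along these lines. The `retry_problems` function is hypothetical, and it assumes the client answers every request in a single retry.

```python
def retry_problems(original: dict, result: dict, retry: dict) -> list[str]:
    """Hypothetical test helper: list the ways a retry breaks the rules."""
    problems = []
    if retry["id"] == original["id"]:
        problems.append("retry must use a new id")
    # Assumption: every key in inputRequests gets an answer in this retry.
    asked = set(result.get("inputRequests", {}))
    answered = set(retry["params"].get("inputResponses", {}))
    if asked != answered:
        problems.append("inputResponses keys must match inputRequests keys")
    if retry["params"].get("requestState") != result.get("requestState"):
        problems.append("requestState must be echoed exactly")
    return problems


original = {"id": 1, "params": {"name": "bookVacation"}}
result = {
    "inputRequests": {"bookingConfirmation": {}},
    "requestState": "opaque-string-from-the-server",
}
retry = {
    "id": 2,
    "params": {
        "name": "bookVacation",
        "inputResponses": {"bookingConfirmation": {"action": "accept"}},
        "requestState": "opaque-string-from-the-server",
    },
}
problems = retry_problems(original, result, retry)
```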

The server completes the booking and returns a `CallToolResult`. Its `resultType` of `"complete"` indicates that the request completed successfully:

```json theme={null}
{
  "jsonrpc": "2.0",
  "id": 2,
  "result": {
    "resultType": "complete",
    "content": [
      {
        "type": "text",
        "text": "Booked flights EX101 and EX102 and a sea view room at the beachfront hotel."
      }
    ],
    "_meta": {
      "io.modelcontextprotocol/serverInfo": {
        "name": "travel-server",
        "version": "1.0.0"
      }
    }
  }
}
```

#### When to Use Elicitation

Use tool parameters for input that the model can take from the conversation. Use elicitation when the user has to decide or provide something while the server processes a request, such as confirming a deletion or choosing between two matching customers.

If the client didn't declare the mode that the server needs, the server should return a [`MissingRequiredClientCapabilityError`](/specification/2026-07-28/schema#missingrequiredclientcapabilityerror). If the user declines, cancels, or answers no, the server should not carry out the action.
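
A deletion tool that follows this guidance might be sketched as below. The `handle_delete` function, the `recordId` argument, the `confirmDelete` key, and the `delete` callback are hypothetical, and a Python exception stands in for the protocol error response.

```python
class MissingCapability(Exception):
    """Stand-in for a MissingRequiredClientCapabilityError response."""


def text_result(text: str) -> dict:
    return {"resultType": "complete", "content": [{"type": "text", "text": text}]}


def handle_delete(params: dict, modes: set[str], delete) -> dict:
    """Hypothetical tool handler; `modes` holds the modes the client declared."""
    record_id = params["arguments"]["recordId"]  # tool parameter from the model
    response = params.get("inputResponses", {}).get("confirmDelete")
    if response is None:
        if "form" not in modes:
            raise MissingCapability("form elicitation is required")
        schema = {
            "type": "object",
            "properties": {"confirm": {"type": "boolean"}},
            "required": ["confirm"],
        }
        form = {"mode": "form", "message": f"Delete {record_id}?", "requestedSchema": schema}
        return {
            "resultType": "input_required",
            "inputRequests": {"confirmDelete": {"method": "elicitation/create", "params": form}},
        }
    # Act only on an accepted form with an explicit yes.
    accepted = response["action"] == "accept"
    if not (accepted and response.get("content", {}).get("confirm") is True):
        return text_result("Nothing was deleted.")
    delete(record_id)
    return text_result(f"Deleted {record_id}.")
```

An `accept` action only means the user submitted the form, so the sketch still checks the submitted value before deleting anything.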

#### Example: Holiday Booking Approval

A travel booking server can use elicitation for the final booking confirmation. Once the user has selected a vacation package to Barcelona, the server needs final approval and any missing details before it proceeds.

The server elicits confirmation with a structured request that includes the trip summary (Barcelona flights June 15-22, beachfront hotel, total \$3,000) and fields for additional preferences such as seat selection, room type, and travel insurance.

As the booking progresses, the server elicits the remaining information needed to complete the reservation. It might ask for traveler details for the flights, special requests for the hotel, or an emergency contact.
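
One way to chain such rounds is to carry earlier answers in `requestState`. In this sketch the stages, the `contactInfo` key, the `SECRET` value, and the HMAC-signed encoding are all assumptions; the value is opaque to the client, so a server may choose another format.

```python
import base64
import hashlib
import hmac
import json

SECRET = b"replace-with-a-server-secret"  # hypothetical key

# Hypothetical stages: key -> (message, field name, field type).
STAGES = {
    "bookingConfirmation": ("Confirm the booking?", "confirmBooking", "boolean"),
    "contactInfo": ("Emergency contact?", "emergencyContact", "string"),
}


def sign(body: str) -> str:
    return hmac.new(SECRET, body.encode(), hashlib.sha256).hexdigest()


def encode_state(answers: dict) -> str:
    body = base64.urlsafe_b64encode(json.dumps(answers).encode()).decode()
    return f"{body}.{sign(body)}"


def decode_state(state: str) -> dict:
    body, signature = state.rsplit(".", 1)
    if not hmac.compare_digest(signature, sign(body)):
        raise ValueError("requestState was modified")
    return json.loads(base64.urlsafe_b64decode(body))


def done(text: str) -> dict:
    return {"resultType": "complete", "content": [{"type": "text", "text": text}]}


def next_step(params: dict) -> dict:
    """Merge new answers into the state, then ask the next question or finish."""
    answers = decode_state(params["requestState"]) if "requestState" in params else {}
    for key, response in params.get("inputResponses", {}).items():
        if response["action"] != "accept":
            return done("Booking not made.")
        answers[key] = response["content"]
    confirmation = answers.get("bookingConfirmation")
    if confirmation is not None and confirmation.get("confirmBooking") is not True:
        return done("Booking not made.")
    for key, (message, name, kind) in STAGES.items():
        if key not in answers:
            schema = {"type": "object", "properties": {name: {"type": kind}}}
            form = {"mode": "form", "message": message, "requestedSchema": schema}
            return {
                "resultType": "input_required",
                "inputRequests": {key: {"method": "elicitation/create", "params": form}},
                "requestState": encode_state(answers),
            }
    return done("Booked.")
```

The signature detects tampering but does not hide the contents, so this encoding would not suit secrets.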

#### User Interaction Model

Elicitation interactions are designed to be clear, contextual, and respectful of user autonomy:

**Request presentation**: Clients display elicitation requests with clear context about which server is asking, why the information is needed, and how it will be used. The request message explains the purpose while the schema provides structure and validation.
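
A plain-text version of that context could be assembled from the result itself. The `describe_request` function and its wording are hypothetical. It assumes the name in `io.modelcontextprotocol/serverInfo` is acceptable for display, although the server reports that name itself.

```python
SERVER_INFO_KEY = "io.modelcontextprotocol/serverInfo"


def describe_request(result: dict, key: str) -> str:
    """Hypothetical helper: say who is asking, why, and for which fields."""
    server = result.get("_meta", {}).get(SERVER_INFO_KEY, {})
    name = server.get("name", "unknown server")  # self-reported by the server
    params = result["inputRequests"][key]["params"]
    fields = ", ".join(params.get("requestedSchema", {}).get("properties", {}))
    return f"{name} is asking: {params['message']}\nFields: {fields}"


summary = describe_request(
    {
        "inputRequests": {
            "bookingConfirmation": {
                "params": {
                    "message": "Please confirm your booking.",
                    "requestedSchema": {"properties": {"confirmBooking": {}, "roomType": {}}},
                }
            }
        },
        "_meta": {SERVER_INFO_KEY: {"name": "travel-server", "version": "1.0.0"}},
    },
    "bookingConfirmation",
)
```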

**Response options**: Users can provide the requested information through appropriate UI controls (text fields, dropdowns, checkboxes), explicitly decline to provide it, or dismiss the request without making a choice. These map to the `accept`, `decline`, and `cancel` actions. Clients validate responses against the provided schema before returning them to servers.
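
A minimal sketch of building a response follows, assuming that `decline` and `cancel` responses carry no `content`. The `validate` and `make_response` functions are hypothetical and cover only required fields, enums, strings, and booleans; a real client would likely use a full JSON Schema validator.

```python
from typing import Optional

TYPES = {"string": str, "boolean": bool}  # subset used in this sketch


def validate(schema: dict, content: dict) -> list[str]:
    """Hypothetical partial validator: return a list of error messages."""
    errors = [f"{name} is required" for name in schema.get("required", []) if name not in content]
    for name, value in content.items():
        prop = schema["properties"].get(name)
        if prop is None:
            errors.append(f"{name} is not in the schema")
        elif not isinstance(value, TYPES[prop["type"]]):
            errors.append(f"{name} must be a {prop['type']}")
        elif "enum" in prop and value not in prop["enum"]:
            errors.append(f"{name} must be one of the listed options")
    return errors


def make_response(action: str, schema: dict, content: Optional[dict] = None) -> dict:
    """Hypothetical helper: build one entry for inputResponses."""
    if action in ("decline", "cancel"):
        return {"action": action}  # assumption: no content is sent
    if action != "accept":
        raise ValueError(f"unknown action: {action}")
    errors = validate(schema, content or {})
    if errors:
        raise ValueError("; ".join(errors))
    return {"action": "accept", "content": content or {}}


schema = {
    "properties": {
        "confirmBooking": {"type": "boolean"},
        "roomType": {"type": "string", "enum": ["sea view", "city view", "garden view"]},
    },
    "required": ["confirmBooking"],
}
response = make_response("accept", schema, {"confirmBooking": True, "roomType": "sea view"})
```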

**URL handling**: For URL mode, clients show the full URL and gather explicit consent before opening it, and never fetch the URL automatically. The client only learns whether the user consented. The interaction itself stays between the user and the target site.
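
The consent step might be sketched as follows. The `url` field name, the mapping of consent to `accept` or `decline`, and the `confirm` and `open_url` callbacks are assumptions; in a desktop client, `open_url` could be something like Python's `webbrowser.open`.

```python
from urllib.parse import urlsplit


def handle_url_elicitation(params: dict, confirm, open_url) -> dict:
    """Hypothetical handler: show the full URL and open it only after consent."""
    url = params["url"]  # assumed field name
    host = urlsplit(url).hostname  # parses the string, makes no network request
    if not confirm(f"{params['message']}\nOpen {url} (host: {host})?"):
        return {"action": "decline"}
    open_url(url)
    # The response records consent only; nothing entered on the site is returned.
    return {"action": "accept"}


opened = []
outcome = handle_url_elicitation(
    {"message": "Authorize access.", "url": "https://example.com/authorize"},
    confirm=lambda prompt: True,  # stand-in for a consent dialog
    open_url=opened.append,  # stand-in for launching a browser
)
```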

**Privacy considerations**: Servers must not use form mode to request sensitive information such as passwords, API keys, access tokens, or payment credentials. Those interactions belong in URL mode, which keeps the data out of band so it never passes through the client or the LLM context. Clients warn about suspicious requests and let users review form data before sending.
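
One simple way for a client to flag a suspicious form is a keyword check on field names and descriptions. The keyword list and the `suspicious_fields` function are assumptions for illustration; such a heuristic can miss cases and raise false alarms, so it supports user review rather than replacing it.

```python
import re

# Assumed, deliberately incomplete keyword list.
SENSITIVE = re.compile(
    r"password|api[\s_-]?key|token|secret|card[\s_-]?number|cvv",
    re.IGNORECASE,
)


def suspicious_fields(schema: dict) -> list[str]:
    """Hypothetical heuristic: form fields that look like credential requests."""
    return [
        name
        for name, prop in schema.get("properties", {}).items()
        if SENSITIVE.search(name + " " + prop.get("description", ""))
    ]


flagged = suspicious_fields({
    "properties": {
        "roomType": {"type": "string", "description": "Preferred room type at hotel"},
        "apiKey": {"type": "string"},
        "payment": {"type": "string", "description": "Card number"},
    }
})
```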

## Deprecated Features

> [!WARNING]
>
> Roots and sampling are [deprecated](/specification/2026-07-28/deprecated) as of protocol version `2026-07-28` and scheduled for removal. New implementations should use the following alternatives:
>
> * **Roots**: Pass directories or files through tool parameters, resource URIs, or server configuration.
> * **Sampling**: Integrate directly with LLM provider APIs. The protocol does not define a replacement for requesting completions through the client.
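
As a sketch of the alternative to roots, a tool can take the directory as a parameter while server configuration sets the boundary it must stay inside. The `listFiles` tool, its `directory` argument, the `allowed_base` setting, and the containment check are hypothetical, and `inputSchema` is assumed as the tool definition field. `Path.is_relative_to` needs Python 3.9 or later.

```python
import tempfile
from pathlib import Path

# Hypothetical tool definition: the directory arrives as a tool parameter.
LIST_FILES_TOOL = {
    "name": "listFiles",
    "inputSchema": {
        "type": "object",
        "properties": {"directory": {"type": "string"}},
        "required": ["directory"],
    },
}


def list_files(arguments: dict, allowed_base: Path) -> list[str]:
    """Hypothetical handler; `allowed_base` comes from server configuration."""
    base = allowed_base.resolve()
    directory = (base / arguments["directory"]).resolve()
    # Resolving first means ".." segments and symlinks are checked too.
    if not directory.is_relative_to(base):
        raise PermissionError("directory is outside the configured base")
    return sorted(entry.name for entry in directory.iterdir())


with tempfile.TemporaryDirectory() as tmp:
    (Path(tmp) / "trips").mkdir()
    (Path(tmp) / "trips" / "barcelona.txt").write_text("June 15-22")
    names = list_files({"directory": "trips"}, Path(tmp))
```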