# Understanding MCP servers
Source: https://modelcontextprotocol.io/docs/2026-07-28/learn/server-concepts

MCP servers are programs that expose specific capabilities to AI applications through standardized protocol interfaces.

Common examples include file system servers for document access, database servers for data queries, GitHub servers for code management, Slack servers for team communication, and calendar servers for scheduling.

## Core Server Features

Servers provide functionality through three building blocks:

| Feature | Explanation | Examples | Who controls it |
| - | - | - | - |
| **Tools** | Functions that the model calls, based on the user's request, and the server runs. Tools can write to databases, call external APIs, modify files, or trigger other logic. | Search flights, send messages, create calendar events | Model |
| **Resources** | Passive data sources that provide read-only access to information for context, such as file contents, database schemas, or API documentation. | Retrieve documents, access knowledge bases, read calendars | Application |
| **Prompts** | Pre-built instruction templates that tell the model to work with specific tools and resources. | Plan a vacation, summarize my meetings, draft an email | User |

We will use a hypothetical travel planning scenario to show the role of each feature and how the features work together. Examples with a `jsonrpc` field are complete messages; the rest are excerpts.

Every request carries the [protocol version and client capabilities](/docs/2026-07-28/learn/architecture#statelessness-and-discovery) in `_meta`, and every result has a [`resultType`](/specification/2026-07-28/basic/index#responses).
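
Because the same metadata travels with every request, a client might attach it in one place. This is a minimal sketch, assuming the `_meta` keys and values used in this page's JSON examples; `build_request` is a hypothetical helper, not part of an MCP SDK.

```python
import json
from typing import Any


def build_request(request_id: int, method: str, params: dict[str, Any]) -> dict[str, Any]:
    """Hypothetical helper: wrap params in a JSON-RPC request that carries _meta."""
    client_meta = {
        "io.modelcontextprotocol/protocolVersion": "2026-07-28",
        "io.modelcontextprotocol/clientInfo": {"name": "example-client", "version": "1.0.0"},
        "io.modelcontextprotocol/clientCapabilities": {"elicitation": {}},
    }
    # Keep any _meta entries the caller supplied, then add the client's own.
    meta = {**params.get("_meta", {}), **client_meta}
    return {
        "jsonrpc": "2.0",
        "id": request_id,
        "method": method,
        "params": {**params, "_meta": meta},
    }


request = build_request(2, "resources/read", {"uri": "calendar://events/2027-06"})
print(json.dumps(request, indent=2))
```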

### Tools

Tools enable AI models to perform actions. Each tool defines a specific operation with typed inputs and outputs. The model requests tool execution based on context.

#### How Tools Work

Tools are schema-defined interfaces that models can call. Each tool performs a single operation, and MCP uses JSON Schema to define and validate its inputs and outputs. Tools may require user consent before execution, which helps users stay in control of the actions a model takes.

**Protocol operations:**

| Method | Purpose | Returns |
| - | - | - |
| `tools/list` | Discover available tools | Array of tool definitions with schemas |
| `tools/call` | Execute a specific tool | Tool execution result |

**Example tool definition, as returned by `tools/list`:**

```json theme={null}
{
  "name": "searchFlights",
  "title": "Search Flights",
  "description": "Search for available flights",
  "inputSchema": {
    "type": "object",
    "properties": {
      "origin": { "type": "string", "description": "Departure city" },
      "destination": { "type": "string", "description": "Arrival city" },
      "date": {
        "type": "string",
        "format": "date",
        "description": "Travel date"
      }
    },
    "required": ["origin", "destination", "date"]
  },
  "outputSchema": {
    "type": "object",
    "properties": {
      "flights": {
        "type": "array",
        "items": {
          "type": "object",
          "properties": {
            "flightNumber": { "type": "string" },
            "priceUsd": { "type": "number" }
          },
          "required": ["flightNumber", "priceUsd"]
        }
      }
    },
    "required": ["flights"]
  }
}
```
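
To show what validation against `inputSchema` involves, the sketch below checks only the keywords this schema uses: `required`, string `type`, and the `date` format. `check_arguments` is a hypothetical helper that handles this small subset by hand; a real server would more likely use a full JSON Schema validator.

```python
import re
from datetime import date
from typing import Any

INPUT_SCHEMA = {
    "type": "object",
    "properties": {
        "origin": {"type": "string"},
        "destination": {"type": "string"},
        "date": {"type": "string", "format": "date"},
    },
    "required": ["origin", "destination", "date"],
}


def is_date(value: str) -> bool:
    """Return True for a real calendar date written as YYYY-MM-DD."""
    if not re.fullmatch(r"\d{4}-\d{2}-\d{2}", value):
        return False
    try:
        date.fromisoformat(value)
    except ValueError:
        return False
    return True


def check_arguments(schema: dict[str, Any], arguments: dict[str, Any]) -> list[str]:
    """Hypothetical helper: covers only required, string type, and date format."""
    errors = [
        f"missing required argument: {name}"
        for name in schema.get("required", [])
        if name not in arguments
    ]
    for name, rules in schema["properties"].items():
        if name not in arguments:
            continue  # A missing required argument was already reported above.
        value = arguments[name]
        if rules["type"] == "string" and not isinstance(value, str):
            errors.append(f"{name} must be a string")
        elif rules.get("format") == "date" and not is_date(value):
            errors.append(f"{name} must be a YYYY-MM-DD date")
    return errors


errors = check_arguments(INPUT_SCHEMA, {"origin": "New York", "date": "June 15"})
print(errors)
# ['missing required argument: destination', 'date must be a YYYY-MM-DD date']
```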

#### Example: Travel Booking

Tools enable AI applications to perform actions on behalf of users. In a travel planning scenario, the AI application might use several tools to help book a vacation:

**Flight Search**

Queries multiple airlines and returns structured flight options. The arguments in the `tools/call` request conform to the tool's `inputSchema`:

```json theme={null}
{
  "jsonrpc": "2.0",
  "id": 1,
  "method": "tools/call",
  "params": {
    "name": "searchFlights",
    "arguments": {
      "origin": "New York",
      "destination": "Barcelona",
      "date": "2027-06-15"
    },
    "_meta": {
      "io.modelcontextprotocol/protocolVersion": "2026-07-28",
      "io.modelcontextprotocol/clientInfo": {
        "name": "example-client",
        "version": "1.0.0"
      },
      "io.modelcontextprotocol/clientCapabilities": { "elicitation": {} }
    }
  }
}
```

The result's `structuredContent` conforms to the tool's `outputSchema`. For backwards compatibility, the result also includes the serialized JSON as text:

```json theme={null}
{
  "jsonrpc": "2.0",
  "id": 1,
  "result": {
    "resultType": "complete",
    "content": [
      {
        "type": "text",
        "text": "{\"flights\":[{\"flightNumber\":\"EX101\",\"priceUsd\":640}]}"
      }
    ],
    "structuredContent": {
      "flights": [{ "flightNumber": "EX101", "priceUsd": 640 }]
    },
    "_meta": {
      "io.modelcontextprotocol/serverInfo": {
        "name": "travel-server",
        "version": "1.0.0"
      }
    }
  }
}
```

The other tools are called the same way, with their own `name` and `arguments`.

**Calendar Blocking**

Marks the travel dates in the user's calendar.

```json theme={null}
{
  "name": "createCalendarEvent",
  "arguments": {
    "title": "Barcelona Trip",
    "startDate": "2027-06-15",
    "endDate": "2027-06-22"
  }
}
```

**Email Notification**

Sends an automated out-of-office message to colleagues.

```json theme={null}
{
  "name": "sendEmail",
  "arguments": {
    "to": "team@example.com",
    "subject": "Out of Office",
    "body": "I am out of the office from June 15 to June 22."
  }
}
```
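
Since every call has the same `name` and `arguments` shape, a server can route calls through a lookup table and build results in one place. This sketch assumes hypothetical function names, returns the sample flight from this page instead of querying airlines, and assumes JSON-RPC's `-32602` (Invalid params) code for an unknown tool.

```python
import json
from typing import Any


def search_flights(arguments: dict[str, Any]) -> dict[str, Any]:
    """Hypothetical handler: returns fixed sample data and ignores its arguments."""
    return {"flights": [{"flightNumber": "EX101", "priceUsd": 640}]}


TOOLS = {"searchFlights": search_flights}


def handle_tools_call(request: dict[str, Any]) -> dict[str, Any]:
    """Hypothetical dispatcher for tools/call requests."""
    params = request["params"]
    envelope = {"jsonrpc": "2.0", "id": request["id"]}
    handler = TOOLS.get(params["name"])
    if handler is None:
        # Assumption: an unknown tool is reported as JSON-RPC "Invalid params".
        error = {"code": -32602, "message": f"Unknown tool: {params['name']}"}
        return {**envelope, "error": error}

    structured = handler(params.get("arguments", {}))
    result = {
        "resultType": "complete",
        # Serializing the same object keeps the text and structured forms in sync.
        "content": [{"type": "text", "text": json.dumps(structured, separators=(",", ":"))}],
        "structuredContent": structured,
        "_meta": {
            "io.modelcontextprotocol/serverInfo": {"name": "travel-server", "version": "1.0.0"}
        },
    }
    return {**envelope, "result": result}


response = handle_tools_call({
    "jsonrpc": "2.0",
    "id": 1,
    "method": "tools/call",
    "params": {
        "name": "searchFlights",
        "arguments": {"origin": "New York", "destination": "Barcelona", "date": "2027-06-15"},
    },
})
print(response["result"]["content"][0]["text"])
# {"flights":[{"flightNumber":"EX101","priceUsd":640}]}
```

The sample request omits `_meta` for brevity. Adding a tool such as `createCalendarEvent` would mean adding one handler and one entry in `TOOLS`.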

#### User Interaction Model

Tools are model-controlled: the model decides when to call them, and the AI application sends the calls to the server. Even so, MCP emphasizes human oversight.

For trust and safety, applications can keep users in control through mechanisms such as:

* Tool lists in the UI that let users choose which tools are available in a given interaction
* Approval dialogs for individual tool executions
* Permission settings for pre-approving certain safe operations
* Activity logs that show all tool executions with their results
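
These controls can be combined into a single gate that every model-requested call passes through. The `ToolGate` class and its callbacks are hypothetical, and the policy order (enabled, then pre-approved, then ask) is one reasonable choice rather than something the protocol prescribes.

```python
from dataclasses import dataclass, field
from typing import Any, Callable


@dataclass
class ToolGate:
    """Hypothetical application-side gate between the model and the server."""

    enabled: set[str]  # Tools the user made available.
    pre_approved: set[str]  # Tools that run without an approval dialog.
    ask_user: Callable[[str, dict[str, Any]], bool]  # Stands in for the dialog.
    call_server: Callable[[str, dict[str, Any]], Any]  # Stands in for tools/call.
    log: list[dict[str, Any]] = field(default_factory=list)

    def run(self, name: str, arguments: dict[str, Any]) -> Any:
        result = None
        if name not in self.enabled:
            status = "disabled"
        elif name not in self.pre_approved and not self.ask_user(name, arguments):
            status = "denied"
        else:
            status = "executed"
            result = self.call_server(name, arguments)
        # Record blocked attempts as well as executed calls.
        self.log.append({"tool": name, "status": status, "result": result})
        return result


gate = ToolGate(
    enabled={"searchFlights", "sendEmail"},
    pre_approved={"searchFlights"},
    ask_user=lambda name, arguments: False,  # Simulate a user who declines.
    call_server=lambda name, arguments: f"{name} ok",
)
for tool in ("searchFlights", "sendEmail", "createCalendarEvent"):
    gate.run(tool, {})
print([entry["status"] for entry in gate.log])
# ['executed', 'denied', 'disabled']
```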

### Resources

Resources provide structured access to information that the AI application can retrieve and provide to models as context.

#### How Resources Work

Resources expose data from files, APIs, databases, or any other source that a model needs as context. Applications can access this information directly and decide how to use it, such as selecting relevant portions, searching with embeddings, or passing it all to the model.

Each resource has a unique URI (e.g., `file:///path/to/document.md`) and can declare its MIME type for appropriate content handling.

Resources support two discovery patterns:

* **Direct Resources** - fixed URIs that point to specific data. Example: `calendar://events/2027-06` - returns calendar availability for June 2027
* **Resource Templates** - parameterized URIs for flexible queries. Example: `travel://activities/{city}/{category}` - returns activities by city and category, so `travel://activities/Barcelona/museums` returns all museums in Barcelona

Resource Templates can include metadata such as title, description, and expected MIME type, making them discoverable and self-documenting.
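
A template is used in two directions: the client fills in values to build a URI, and the server recovers the values from the URI it receives. This is a minimal sketch, assuming only simple `{name}` placeholders that each span one path segment; `expand` and `match` are hypothetical helpers, not a full URI template implementation.

```python
import re
from typing import Optional
from urllib.parse import quote, unquote

PARAM = re.compile(r"\{(\w+)\}")


def expand(template: str, values: dict[str, str]) -> str:
    """Hypothetical client-side helper: substitute percent-encoded values."""
    return PARAM.sub(lambda m: quote(values[m.group(1)], safe=""), template)


def match(template: str, uri: str) -> Optional[dict[str, str]]:
    """Hypothetical server-side helper: extract values, or None if the URI does not fit."""
    # split() alternates literal text (even indices) and parameter names (odd indices).
    parts = PARAM.split(template)
    pattern = "".join(
        re.escape(part) if index % 2 == 0 else f"(?P<{part}>[^/]+)"
        for index, part in enumerate(parts)
    )
    found = re.fullmatch(pattern, uri)
    if found is None:
        return None
    return {name: unquote(value) for name, value in found.groupdict().items()}


template = "travel://activities/{city}/{category}"
uri = expand(template, {"city": "New York", "category": "museums"})
print(uri)  # travel://activities/New%20York/museums
print(match(template, uri))  # {'city': 'New York', 'category': 'museums'}
```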

**Protocol operations:**

| Method | Purpose | Returns |
| - | - | - |
| `resources/list` | List available direct resources | Array of resource descriptors |
| `resources/templates/list` | Discover resource templates | Array of resource template definitions |
| `resources/read` | Retrieve resource contents | Resource data with metadata |
| `completion/complete` | Suggest parameter values | Array of suggested values |
| `subscriptions/listen` | Monitor resource changes | Stream of update notifications |

To watch specific resources for changes, a client sends a [`subscriptions/listen`](/specification/2026-07-28/basic/patterns/subscriptions) request with the resource URIs listed in the `resourceSubscriptions` filter. Servers that support update notifications for individual resources declare `"subscribe": true` in their `resources` capability. The server delivers `notifications/resources/updated` on the resulting stream whenever a watched resource changes.
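
On the server side, this amounts to remembering which URIs each stream asked for. In the sketch below, `ResourceWatcher` is hypothetical, a list stands in for the stream, URIs are compared by exact match, and the notification's `params` hold the `uri` and, in `_meta`, the `io.modelcontextprotocol/subscriptionId`; see the linked specification for the exact message shapes.

```python
from typing import Any


class ResourceWatcher:
    """Hypothetical server-side registry of open subscription streams."""

    def __init__(self) -> None:
        self._streams: list[tuple[int | str, set[str], list[dict[str, Any]]]] = []

    def listen(
        self, subscription_id: int | str, resource_subscriptions: list[str]
    ) -> list[dict[str, Any]]:
        """Register a filter and return the list that stands in for its stream."""
        stream: list[dict[str, Any]] = []
        self._streams.append((subscription_id, set(resource_subscriptions), stream))
        return stream

    def resource_changed(self, uri: str) -> None:
        """Notify only the streams whose filter contains this URI."""
        for subscription_id, watched, stream in self._streams:
            if uri in watched:
                stream.append({
                    "jsonrpc": "2.0",
                    "method": "notifications/resources/updated",
                    "params": {
                        "_meta": {
                            "io.modelcontextprotocol/subscriptionId": subscription_id
                        },
                        "uri": uri,
                    },
                })


watcher = ResourceWatcher()
stream = watcher.listen(4, ["calendar://events/2027-06"])
watcher.resource_changed("travel://preferences/europe")  # Not watched, so ignored.
watcher.resource_changed("calendar://events/2027-06")
print(len(stream))  # 1
```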

#### Example: Getting Travel Planning Context

Continuing with the travel planning example, resources provide the AI application with access to relevant information:

* **Calendar data** (`calendar://events/2027-06`) - Checks user availability
* **Travel documents** (`file:///Documents/Travel/passport.pdf`) - Accesses important documents
* **Travel preferences** (`travel://preferences/europe`) - Looks up preferred airlines and hotel types
* **Previous itineraries** (`travel://past-trips/spain-2023`) - References past trips
* **Weather forecast** (`weather://forecast/Barcelona/2027-06-15`) - Looks up the weather for a travel date

The AI application retrieves these resources and decides how to process them: it can select a subset of the data using embeddings or keyword search, or pass the raw data directly to the model.

In this case, the application provides calendar data, weather information, travel preferences, and past trips, so the model can check availability, account for the weather, and follow the user's preferences.
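
As one illustration of the keyword search option, an application could rank resources by how many words they share with the user's request. The `select_context` helper and the resource texts are made up for this sketch, and word overlap is only a simple stand-in for more capable ranking.

```python
import re


def words(text: str) -> set[str]:
    """Split text into a set of lowercase alphanumeric words."""
    return set(re.findall(r"[a-z0-9]+", text.lower()))


def select_context(query: str, resources: dict[str, str], limit: int) -> list[str]:
    """Hypothetical helper: return the URIs that share the most words with the query."""
    query_words = words(query)
    scores = {uri: len(query_words & words(text)) for uri, text in resources.items()}
    ranked = sorted(scores, key=lambda uri: scores[uri], reverse=True)
    # Drop resources with no overlap, then keep at most `limit` URIs.
    return [uri for uri in ranked if scores[uri] > 0][:limit]


# Placeholder contents, invented for illustration.
resources = {
    "calendar://events/2027-06": "Busy June 3 to June 4",
    "travel://preferences/europe": "Prefers a boutique hotel and direct flights",
    "travel://past-trips/spain-2023": "Barcelona hotel near the beach, Madrid museums",
}
selected = select_context("hotel in Barcelona", resources, limit=2)
print(selected)
# ['travel://past-trips/spain-2023', 'travel://preferences/europe']
```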

The AI application reads each resource with a `resources/read` request:

```json theme={null}
{
  "jsonrpc": "2.0",
  "id": 2,
  "method": "resources/read",
  "params": {
    "uri": "calendar://events/2027-06",
    "_meta": {
      "io.modelcontextprotocol/protocolVersion": "2026-07-28",
      "io.modelcontextprotocol/clientInfo": {
        "name": "example-client",
        "version": "1.0.0"
      },
      "io.modelcontextprotocol/clientCapabilities": {
        "elicitation": {}
      }
    }
  }
}
```

The result contains the resource contents and two [caching hints](/specification/2026-07-28/server/utilities/caching). `ttlMs` is how long the client may consider the result fresh, in milliseconds, and a `cacheScope` of `"private"` means that caches must not share it across authorization contexts:

```json theme={null}
{
  "jsonrpc": "2.0",
  "id": 2,
  "result": {
    "resultType": "complete",
    "contents": [
      {
        "uri": "calendar://events/2027-06",
        "mimeType": "application/json",
        "text": "{\"busy\":[{\"startDate\":\"2027-06-03\",\"endDate\":\"2027-06-04\"}]}"
      }
    ],
    "ttlMs": 60000,
    "cacheScope": "private",
    "_meta": {
      "io.modelcontextprotocol/serverInfo": {
        "name": "calendar-email-server",
        "version": "1.0.0"
      }
    }
  }
}
```
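
A client could honor both hints with a small cache. This is a minimal sketch with a hypothetical `ResourceCache` class, assuming each authorization context can be identified by a string. It keys every entry by that context, so a `"private"` result is never shared.

```python
import time
from typing import Any, Callable, Optional


class ResourceCache:
    """Hypothetical client-side cache for resources/read results."""

    def __init__(self, clock: Callable[[], float] = time.monotonic) -> None:
        self._clock = clock  # Returns seconds; injectable to simulate time passing.
        self._entries: dict[tuple[str, str], tuple[float, dict[str, Any]]] = {}

    def put(self, auth_context: str, uri: str, result: dict[str, Any]) -> None:
        # ttlMs is in milliseconds, so convert it to the clock's seconds.
        expires_at = self._clock() + result["ttlMs"] / 1000
        self._entries[(auth_context, uri)] = (expires_at, result)

    def get(self, auth_context: str, uri: str) -> Optional[dict[str, Any]]:
        key = (auth_context, uri)
        entry = self._entries.get(key)
        if entry is None:
            return None
        expires_at, result = entry
        if self._clock() >= expires_at:
            del self._entries[key]  # Stale: the caller should read the resource again.
            return None
        return result


now = [0.0]
cache = ResourceCache(clock=lambda: now[0])
uri = "calendar://events/2027-06"
cache.put("user-a", uri, {"ttlMs": 60000, "cacheScope": "private", "contents": []})

fresh = cache.get("user-a", uri) is not None
shared = cache.get("user-b", uri) is not None
now[0] = 61.0
after_ttl = cache.get("user-a", uri) is not None
print(fresh, shared, after_ttl)  # True False False
```

Keying everything by context is the conservative choice: it gives up reuse across users, but it does not depend on reading `cacheScope` correctly.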

**Resource template examples:**

From a weather server:

```json theme={null}
{
  "uriTemplate": "weather://forecast/{city}/{date}",
  "name": "weather-forecast",
  "title": "Weather Forecast",
  "description": "Get weather forecast for any city and date",
  "mimeType": "application/json"
}
```

From a travel server:

```json theme={null}
{
  "uriTemplate": "travel://flights/{origin}/{destination}",
  "name": "flight-search",
  "title": "Flight Search",
  "description": "Search available flights between two airports",
  "mimeType": "application/json"
}
```

These templates enable flexible queries. For weather data, users can access forecasts for any city/date combination. For flights, they can search routes between any two airports.

#### Parameter Completion

Servers that declare the `completions` capability can suggest values for template parameters. For example:

* Typing "Par" for `city` in `weather://forecast/{city}/{date}` might suggest "Paris" or "Park City"
* Typing "JF" for `origin` in `travel://flights/{origin}/{destination}` might suggest "JFK"

When a template has multiple parameters, clients should include the values that are already resolved in `context.arguments`, so the server can narrow its suggestions. Here, the user has chosen `JFK` as the `origin` and typed "Bar" for the `destination`:

```json theme={null}
{
  "jsonrpc": "2.0",
  "id": 3,
  "method": "completion/complete",
  "params": {
    "ref": {
      "type": "ref/resource",
      "uri": "travel://flights/{origin}/{destination}"
    },
    "argument": {
      "name": "destination",
      "value": "Bar"
    },
    "context": {
      "arguments": {
        "origin": "JFK"
      }
    },
    "_meta": {
      "io.modelcontextprotocol/protocolVersion": "2026-07-28",
      "io.modelcontextprotocol/clientInfo": {
        "name": "example-client",
        "version": "1.0.0"
      },
      "io.modelcontextprotocol/clientCapabilities": { "elicitation": {} }
    }
  }
}
```

The server suggests the airport codes for Barcelona and Barbados, which both have flights from JFK:

```json theme={null}
{
  "jsonrpc": "2.0",
  "id": 3,
  "result": {
    "resultType": "complete",
    "completion": {
      "values": ["BCN", "BGI"],
      "total": 2,
      "hasMore": false
    },
    "_meta": {
      "io.modelcontextprotocol/serverInfo": {
        "name": "travel-server",
        "version": "1.0.0"
      }
    }
  }
}
```

Completion helps users find valid values without knowing the exact format, such as an airport code, in advance.
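
A server might produce such suggestions by narrowing candidates with `context.arguments` and then matching the typed prefix. In this sketch, `complete_destination`, the `limit` parameter, and the airport tables are assumptions; the routes are sample data, not real schedules.

```python
from typing import Any

# Sample data for illustration only.
AIRPORT_NAMES = {"BCN": "Barcelona", "BGI": "Barbados", "BRI": "Bari", "CDG": "Paris"}
ROUTES = {"JFK": ["BCN", "BGI", "CDG"]}


def complete_destination(params: dict[str, Any], limit: int = 100) -> dict[str, Any]:
    """Hypothetical handler: build the `completion` object for `destination`."""
    typed = params["argument"]["value"].lower()
    origin = params.get("context", {}).get("arguments", {}).get("origin")
    # A resolved origin restricts candidates to destinations served from it.
    candidates = ROUTES.get(origin, []) if origin else list(AIRPORT_NAMES)
    matches = [
        code
        for code in candidates
        if code.lower().startswith(typed) or AIRPORT_NAMES[code].lower().startswith(typed)
    ]
    return {"values": matches[:limit], "total": len(matches), "hasMore": len(matches) > limit}


argument = {"name": "destination", "value": "Bar"}
narrowed = complete_destination({"argument": argument, "context": {"arguments": {"origin": "JFK"}}})
unnarrowed = complete_destination({"argument": argument})
print(narrowed["values"])  # ['BCN', 'BGI']
print(unnarrowed["values"])  # ['BCN', 'BGI', 'BRI']
```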

#### User Interaction Model

Resources are application-driven: the application decides how to retrieve, process, and present the available context. Common interaction patterns include:

* Tree or list views for browsing resources in familiar folder-like structures
* Search and filter interfaces for finding specific resources
* Automatic context inclusion or smart suggestions based on heuristics or AI selection
* Manual or bulk selection interfaces for including single or multiple resources

The protocol doesn't mandate a specific UI, so applications can implement resource discovery however suits their needs: resource pickers with previews, suggestions based on the current conversation, bulk selection, or integration with existing file browsers and data explorers.

### Prompts

Prompts are reusable templates. They let MCP server authors offer parameterized prompts for a domain or show how best to use the server.

#### How Prompts Work

Prompts are structured templates that define expected inputs and interaction patterns. They are user-controlled: the user invokes them explicitly, and they are not triggered automatically. Prompts can reference available resources and tools to describe a complete workflow. Like resource templates, prompts support parameter completion to help users discover valid argument values.

**Protocol operations:**

| Method | Purpose | Returns |
| - | - | - |
| `prompts/list` | Discover available prompts | Array of prompt definitions, including the arguments each one accepts |
| `prompts/get` | Retrieve a prompt | Array of prompt messages |
| `completion/complete` | Suggest argument values | Array of suggested values |

#### Example: Streamlined Workflows

Prompts provide structured templates for common tasks. In the travel planning context:

**"Plan a vacation" prompt, as returned by `prompts/list`:**

```json theme={null}
{
  "name": "plan-vacation",
  "title": "Plan a vacation",
  "description": "Guide through vacation planning process",
  "arguments": [
    {
      "name": "origin",
      "description": "City to depart from",
      "required": true
    },
    {
      "name": "destination",
      "description": "City to visit",
      "required": true
    },
    {
      "name": "departureDate",
      "description": "First day of the trip, as YYYY-MM-DD",
      "required": true
    },
    {
      "name": "returnDate",
      "description": "Last day of the trip, as YYYY-MM-DD",
      "required": true
    },
    {
      "name": "budget",
      "description": "Total budget in USD",
      "required": false
    },
    {
      "name": "travelers",
      "description": "Number of travelers",
      "required": false
    },
    {
      "name": "interests",
      "description": "Comma-separated list of interests"
    }
  ]
}
```

Prompt arguments don't have types. Every value is sent as a string, so use `description` to specify the expected format. Arguments are optional unless `required` is `true`.
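
These rules leave the client two jobs before it calls `prompts/get`: check required arguments and convert values to strings. The sketch below uses a shortened prompt definition and a hypothetical `prepare_arguments` helper; joining lists with commas is an assumption based on the `interests` description.

```python
from datetime import date
from typing import Any

# Shortened version of the plan-vacation definition.
PROMPT = {
    "name": "plan-vacation",
    "arguments": [
        {"name": "destination", "required": True},
        {"name": "departureDate", "required": True},
        {"name": "budget", "required": False},
        {"name": "interests"},  # No "required" field, so optional.
    ],
}


def prepare_arguments(prompt: dict[str, Any], values: dict[str, Any]) -> dict[str, str]:
    """Hypothetical helper: enforce required arguments and stringify every value."""
    missing = [
        arg["name"]
        for arg in prompt["arguments"]
        if arg.get("required", False) and arg["name"] not in values
    ]
    if missing:
        raise ValueError(f"Missing required arguments: {', '.join(missing)}")
    return {
        # Lists become comma-separated text; str() renders a date as YYYY-MM-DD.
        name: ", ".join(value) if isinstance(value, list) else str(value)
        for name, value in values.items()
    }


arguments = prepare_arguments(PROMPT, {
    "destination": "Barcelona",
    "departureDate": date(2027, 6, 15),
    "budget": 3000,
    "interests": ["beaches", "architecture", "food"],
})
print(arguments)
```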

Instead of relying on unstructured natural language input, prompts enable:

1. Selection of the "Plan a vacation" template
2. Structured input: New York to Barcelona, June 15-22, \$3000, 2 travelers, interested in beaches, architecture, and food
3. Consistent workflow execution based on the template

#### User Interaction Model

Prompts are user-controlled, requiring explicit invocation. The protocol gives implementers freedom to design interfaces that feel natural within their application. Key principles include:

* Easy discovery of available prompts
* Clear descriptions of what each prompt does
* Natural argument input with validation
* Transparent display of the prompt's underlying template

Applications typically expose prompts through UI patterns such as:

* Slash commands (typing "/" to see available prompts like /plan-vacation)
* Command palettes for searchable access
* Dedicated UI buttons for frequently used prompts
* Context menus that suggest relevant prompts

## Server Instructions

A server can return `instructions` in its [`server/discover`](/specification/2026-07-28/server/discover) result to tell the model how to use the server as a whole, such as the order in which to call its tools. The AI application can add them to the model's context.

```json theme={null}
{
  "instructions": "Call searchFlights and searchHotels before bookVacation. Search results expire after 10 minutes."
}
```

The model might not see or follow the instructions, so enforce permissions and limits in the server's code. The `description` in `serverInfo` is for display and logging, not for the model.
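
For the example instructions, enforcement could mean rejecting a booking unless both searches happened recently. This is a sketch under the assumption that each search returns an ID that the model passes back to `bookVacation`; the IDs, `SearchLedger`, and `book_vacation` are all hypothetical.

```python
import time
import uuid
from typing import Callable

SEARCH_TTL_SECONDS = 10 * 60  # "Search results expire after 10 minutes."


class SearchLedger:
    """Hypothetical record of which searches ran and when."""

    def __init__(self, clock: Callable[[], float] = time.monotonic) -> None:
        self._clock = clock
        self._searches: dict[str, tuple[str, float]] = {}

    def record(self, tool: str) -> str:
        """Store a search and return an ID for the tool result (assumed design)."""
        search_id = uuid.uuid4().hex
        self._searches[search_id] = (tool, self._clock())
        return search_id

    def require_fresh(self, tool: str, search_id: str) -> None:
        """Raise unless the ID belongs to an unexpired search by this tool."""
        entry = self._searches.get(search_id)
        if entry is None or entry[0] != tool:
            raise ValueError(f"Call {tool} before bookVacation")
        if self._clock() - entry[1] > SEARCH_TTL_SECONDS:
            raise ValueError(f"{tool} results expired, search again")


def book_vacation(ledger: SearchLedger, flight_search: str, hotel_search: str) -> str:
    # These checks apply whether or not the model read the instructions.
    ledger.require_fresh("searchFlights", flight_search)
    ledger.require_fresh("searchHotels", hotel_search)
    return "booked"


now = [0.0]
ledger = SearchLedger(clock=lambda: now[0])
flights, hotels = ledger.record("searchFlights"), ledger.record("searchHotels")
print(book_vacation(ledger, flights, hotels))  # booked

now[0] = 601.0
try:
    book_vacation(ledger, flights, hotels)
except ValueError as error:
    print(error)  # searchFlights results expired, search again
```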

## Bringing Servers Together

MCP is most useful when multiple servers work together, combining their specialized capabilities through a unified interface.

### Example: Multi-Server Travel Planning

Consider a personalized AI travel planner application with three connected servers:

* **Travel Server** - Handles flights, hotels, and itineraries
* **Weather Server** - Provides climate data and forecasts
* **Calendar/Email Server** - Manages schedules and communications

#### The Complete Flow

1. **User invokes a prompt with parameters:**

   The user picks "Plan a vacation" and fills in its arguments. The client sends a `prompts/get` request to the Travel Server:

   ```json theme={null}
   {
     "jsonrpc": "2.0",
     "id": 4,
     "method": "prompts/get",
     "params": {
       "name": "plan-vacation",
       "arguments": {
         "origin": "New York",
         "destination": "Barcelona",
         "departureDate": "2027-06-15",
         "returnDate": "2027-06-22",
         "budget": "3000",
         "travelers": "2",
         "interests": "beaches, architecture, food"
       },
       "_meta": {
         "io.modelcontextprotocol/protocolVersion": "2026-07-28",
         "io.modelcontextprotocol/clientInfo": {
           "name": "example-client",
           "version": "1.0.0"
         },
         "io.modelcontextprotocol/clientCapabilities": { "elicitation": {} }
       }
     }
   }
   ```

   The server returns messages that the AI application adds to the conversation:

   ```json theme={null}
   {
     "jsonrpc": "2.0",
     "id": 4,
     "result": {
       "resultType": "complete",
       "description": "Guide through vacation planning process",
       "messages": [
         {
           "role": "user",
           "content": {
             "type": "text",
             "text": "Plan a vacation from New York to Barcelona for 2 travelers, from 2027-06-15 to 2027-06-22, with a total budget of $3000. Interests: beaches, architecture, food.\n\nUse the calendar, travel preferences, and past trips provided as context. Search for flights and hotels within the budget, and check the weather for the travel dates. Propose one package. After the user agrees, book it, add the trip to the calendar, and email a confirmation."
           }
         }
       ],
       "_meta": {
         "io.modelcontextprotocol/serverInfo": {
           "name": "travel-server",
           "version": "1.0.0"
         }
       }
     }
   }
   ```

2. **User selects resources to include:**
   * `calendar://events/2027-06` (from Calendar/Email Server)
   * `travel://preferences/europe` (from Travel Server)
   * `travel://past-trips/spain-2023` (from Travel Server)

3. **AI processes the request using tools:**

   The AI application first reads all selected resources to gather context for the model: available dates from the calendar, preferred airlines and hotel types from the travel preferences, and previously enjoyed locations from past trips.

   Using this context, the model then follows the prompt provided by the Travel Server. The AI application exposes the tools from all three servers to the model, so a prompt from the Travel Server can lead the model to call `checkWeather` on the Weather Server.

   As a result, the model calls a series of tools:

   * `searchFlights` (from Travel Server) - Queries airlines for New York to Barcelona flights
   * `searchHotels` (from Travel Server) - Finds hotels within the specified budget
   * `checkWeather` (from Weather Server) - Retrieves weather forecasts for the travel dates

   The model then uses this information to book the trip and complete the follow-up steps, and the AI application requests the user's approval where necessary:

   * `bookVacation` (from Travel Server) - Books the flights and hotel. The server asks the user to confirm the booking through [elicitation](/docs/2026-07-28/learn/client-concepts#elicitation)
   * `createCalendarEvent` (from Calendar/Email Server) - Adds the trip to the user's calendar
   * `sendEmail` (from Calendar/Email Server) - Sends confirmation with trip details
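
Step 3 depends on the application knowing which server owns each tool. A minimal sketch of that routing follows, assuming a hypothetical `StubServer` in place of real connections and an assumed `weather-server` name. Rejecting duplicate tool names is one possible policy; prefixing names by server is another.

```python
from dataclasses import dataclass
from typing import Any


@dataclass
class StubServer:
    """Hypothetical stand-in for a connection to one MCP server."""

    name: str
    tools: list[str]  # Names that tools/list would return.

    def call_tool(self, tool: str, arguments: dict[str, Any]) -> str:
        return f"{self.name} ran {tool}"


def build_routes(servers: list[StubServer]) -> dict[str, StubServer]:
    """Map each tool name to the server that provides it."""
    routes: dict[str, StubServer] = {}
    for server in servers:
        for tool in server.tools:
            if tool in routes:
                raise ValueError(f"Duplicate tool name: {tool}")
            routes[tool] = server
    return routes


routes = build_routes([
    StubServer("travel-server", ["searchFlights", "searchHotels", "bookVacation"]),
    StubServer("weather-server", ["checkWeather"]),  # Assumed server name.
    StubServer("calendar-email-server", ["createCalendarEvent", "sendEmail"]),
])

# The model sees one combined tool list; the application picks the server per call.
print(routes["checkWeather"].call_tool("checkWeather", {}))
# weather-server ran checkWeather
```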

**The result:** Through multiple MCP servers, the user researched and booked a Barcelona trip tailored to their schedule. The "Plan a vacation" prompt guided the model to combine Resources (calendar availability and travel history) with Tools (searching flights and hotels, booking them, updating the calendar) across different servers, first gathering context and then executing the booking. A task that could have taken hours was completed in minutes using MCP.