# Versioning
Source: https://modelcontextprotocol.io/docs/2026-07-28/learn/versioning

The Model Context Protocol uses string-based version identifiers in the format
`YYYY-MM-DD`. The date indicates when backwards-incompatible changes were last made.

> [!NOTE]
>
> The protocol version will *not* be incremented when the
> protocol is updated, as long as the changes maintain backwards compatibility. This allows
> for incremental improvements while preserving interoperability.
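
The versioning rule can be sketched in a few lines of Python. This is a minimal
illustration rather than part of the specification: `parse_version` and
`version_after_change` are hypothetical helpers, and the change date in the usage lines
is made up.

```python
from datetime import date


def parse_version(version: str) -> date:
    """Hypothetical helper: validate a YYYY-MM-DD identifier and return its date."""
    parsed = date.fromisoformat(version)  # raises ValueError on malformed input
    # Newer Python releases also accept forms like "20260728", so require a round trip.
    if parsed.isoformat() != version:
        raise ValueError(f"not in YYYY-MM-DD format: {version!r}")
    return parsed


def version_after_change(current: str, changed_on: date, compatible: bool) -> str:
    """Hypothetical helper: return the identifier in effect after a change."""
    parse_version(current)
    # A backwards-compatible change keeps the identifier; an incompatible one
    # replaces it with the date of the change.
    return current if compatible else changed_on.isoformat()


made_up_date = date(2027, 1, 15)  # illustrative only, not a real revision
print(version_after_change("2026-07-28", made_up_date, compatible=True))   # 2026-07-28
print(version_after_change("2026-07-28", made_up_date, compatible=False))  # 2027-01-15
print(max(["2025-11-25", "2026-07-28"]))  # 2026-07-28
```

Because the fields are zero-padded and ordered from year to day, plain string comparison
of well-formed identifiers matches chronological order.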

## Revisions

Revisions may be marked as:

* **Draft**: in-progress specifications, not yet ready for consumption.
* **Current**: the current protocol version, which is ready for use and may continue to
  receive backwards-compatible changes.
* **Final**: past, complete specifications that will not be changed.

The **current** protocol version is [**2026-07-28**](/specification/2026-07-28/).
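
One way to read the three states is by which changes each one can still accept. The
sketch below models that reading; `Revision` and `accepts_change` are hypothetical names,
and treating a Draft as open to any change is an assumption based on it being in progress.

```python
from enum import Enum


class Revision(Enum):
    """Hypothetical model of the three revision states."""

    DRAFT = "draft"
    CURRENT = "current"
    FINAL = "final"


def accepts_change(state: Revision, compatible: bool) -> bool:
    """Hypothetical helper: can a revision in this state take the change?"""
    if state is Revision.DRAFT:
        return True  # assumption: an in-progress draft may change in any way
    if state is Revision.CURRENT:
        return compatible  # only backwards-compatible changes
    return False  # Final revisions are not changed


print(accepts_change(Revision.CURRENT, compatible=True))   # True
print(accepts_change(Revision.CURRENT, compatible=False))  # False
print(accepts_change(Revision.FINAL, compatible=True))     # False
```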

## Feature States

Individual features of the specification may additionally be marked as
**Deprecated** under the
[feature lifecycle and deprecation policy](/community/feature-lifecycle).
A Deprecated feature remains part of the specification but is scheduled for removal.
It documents a migration path (or states that none is required) and stays in the
specification for at least twelve months, or at least ninety days under the policy's
[expedited-removal exception](/community/feature-lifecycle#expedited-removal).
After that period it becomes eligible for removal and may be **Removed**
in a future revision.
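
The two minimum periods translate into simple date arithmetic. The following is a minimal
sketch, assuming the period is counted from the date the feature is marked Deprecated and
that twelve months means the same calendar day one year later; the policy itself is the
authority on how the period is measured. `earliest_removal` is a hypothetical helper.

```python
from datetime import date, timedelta


def earliest_removal(deprecated_on: date, expedited: bool = False) -> date:
    """Hypothetical helper: first date a Deprecated feature is eligible for removal.

    Assumption: the period starts on the date the feature is marked Deprecated.
    """
    if expedited:
        return deprecated_on + timedelta(days=90)
    try:
        # Assumption: twelve months is the same calendar day in the next year.
        return deprecated_on.replace(year=deprecated_on.year + 1)
    except ValueError:
        # February 29 has no counterpart next year; round up to keep the minimum.
        return date(deprecated_on.year + 1, 3, 1)


example = date(2026, 7, 28)  # illustrative deprecation date
print(earliest_removal(example))                  # 2027-07-28
print(earliest_removal(example, expedited=True))  # 2026-10-26
```

The result is a lower bound: the feature stays in the specification until a later
revision actually removes it.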

Features that are currently Deprecated are listed in the
[deprecated features registry](/specification/2026-07-28/deprecated).

## Negotiation

Every request declares the protocol version it is using via the
`io.modelcontextprotocol/protocolVersion` key in its
[`_meta`](/specification/2026-07-28/basic/index#_meta) field, and the server accepts or
rejects each request independently. On Streamable HTTP, the same value is also carried
in the
[`MCP-Protocol-Version` header](/specification/2026-07-28/basic/transports/streamable-http#protocol-version-header).
Clients and servers **MAY** support multiple protocol versions simultaneously.
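
A minimal sketch of a client stamping the version on one request, assuming a JSON-RPC 2.0
envelope with `_meta` nested under `params`. `build_request` is a hypothetical helper,
`tools/list` stands in for any method, and any other `_meta` fields or headers the
specification requires are left out.

```python
import json
from typing import Any, Optional

VERSION_KEY = "io.modelcontextprotocol/protocolVersion"


def build_request(
    request_id: int,
    method: str,
    version: str,
    params: Optional[dict[str, Any]] = None,
) -> tuple[dict[str, str], str]:
    """Hypothetical helper: return (HTTP headers, JSON body) for one request."""
    params = dict(params or {})  # copy so the caller's dict is not mutated
    # Assumption: _meta sits under params. Existing _meta entries are preserved.
    params["_meta"] = {**params.get("_meta", {}), VERSION_KEY: version}
    body = {"jsonrpc": "2.0", "id": request_id, "method": method, "params": params}
    headers = {
        "Content-Type": "application/json",
        # On Streamable HTTP the header carries the same value as _meta.
        "MCP-Protocol-Version": version,
    }
    return headers, json.dumps(body)


headers, body = build_request(1, "tools/list", "2026-07-28")
print(headers["MCP-Protocol-Version"])                   # 2026-07-28
print(json.loads(body)["params"]["_meta"][VERSION_KEY])  # 2026-07-28
```

Deriving the header and the `_meta` entry from a single argument keeps the two values
from drifting apart.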

If the server does not support the requested version, it responds with an
[`UnsupportedProtocolVersionError`](/specification/2026-07-28/basic/versioning#protocol-version-negotiation)
listing the versions it does support. The client can then retry the request with a
mutually supported version, or surface an error to the user if none exists.
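
This retry flow might look like the sketch below. The Python exception is a local stand-in
for the wire-level error, and its `supported` attribute, `request_with_fallback`,
`fake_send`, and the `2099-01-01` version are all hypothetical. Preferring the newest
shared version is one reasonable choice, not a requirement stated here.

```python
from typing import Callable


class UnsupportedProtocolVersionError(Exception):
    """Local stand-in for the protocol error; `supported` is an assumed attribute."""

    def __init__(self, supported: list[str]) -> None:
        super().__init__(f"server supports: {', '.join(supported)}")
        self.supported = supported


def request_with_fallback(
    send: Callable[[str, str], str], method: str, client_versions: list[str]
) -> str:
    """Hypothetical helper: try the client's newest version, then retry once."""
    try:
        # YYYY-MM-DD strings sort chronologically, so max() is the newest.
        return send(method, max(client_versions))
    except UnsupportedProtocolVersionError as err:
        common = set(client_versions) & set(err.supported)
        if not common:
            raise  # no overlap: let the caller surface the error to the user
        return send(method, max(common))


def fake_send(method: str, version: str) -> str:
    """Hypothetical in-process server that checks each request on its own."""
    supported = ["2026-07-28"]
    if version not in supported:
        raise UnsupportedProtocolVersionError(supported)
    return f"{method} handled with {version}"


# "2099-01-01" is a made-up future version that the fake server rejects.
print(request_with_fallback(fake_send, "tools/list", ["2026-07-28", "2099-01-01"]))
# tools/list handled with 2026-07-28
```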

Clients that want to select a version up front can call
[`server/discover`](/specification/2026-07-28/server/discover), an RPC that returns the
server's supported protocol versions, capabilities, and identity in a single request.
Implementing it is mandatory for servers, but calling it is optional for clients: a
client is free to send any request directly and handle a version error if one comes back.
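
A minimal sketch of up-front selection, assuming the discovery result exposes its version
list under a field named `supportedVersions` (check the `server/discover` reference for
the actual schema). `select_version`, `fake_call`, and the `2099-01-01` version are
hypothetical.

```python
from typing import Any, Callable, Optional


def select_version(
    call: Callable[[str], dict[str, Any]], client_versions: list[str]
) -> Optional[str]:
    """Hypothetical helper: return the newest shared version, or None."""
    result = call("server/discover")
    # Assumption: the result field is named "supportedVersions".
    common = set(client_versions) & set(result["supportedVersions"])
    # YYYY-MM-DD strings sort chronologically, so max() is the newest.
    return max(common, default=None)


def fake_call(method: str) -> dict[str, Any]:
    """Hypothetical transport stub; capabilities and identity are omitted."""
    if method != "server/discover":
        raise ValueError(f"unexpected method: {method}")
    return {"supportedVersions": ["2026-07-28"]}


# "2099-01-01" is a made-up version used only for illustration.
print(select_version(fake_call, ["2026-07-28", "2099-01-01"]))  # 2026-07-28
print(select_version(fake_call, ["2099-01-01"]))                # None
```

Discovery costs one extra request at the start, while sending directly costs a retry only
when the first version is rejected.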

For interoperability with servers and clients that implement the
handshake-based protocol revisions (`2025-11-25` and earlier), see
[Backward Compatibility](/specification/2026-07-28/basic/versioning#backward-compatibility-with-initialization-based-versions).